# Commands Claude Tag understands
Source: https://claude.com/docs/claude-tag/users/commands

Commands are short, bang-prefixed words you send after an @-mention. Use them to see the command list, get the link to a channel's settings page, restart a stuck or wrong-context session, check whether Claude is still working in a thread or channel, mute or unmute a thread, turn fast mode on or off, send feedback, list a channel's routines, or fork a thread's conversation into a new thread in the same channel or another one.

A command is `@Claude` followed immediately by one of a few exact words starting with `!`. Claude matches the message against that word and runs a fixed action instead of starting a normal turn.

`!help`, `!configure`, `!restart`, `!status`, `!mute`, and `!unmute` must stand alone: adding any words after one of them makes the message an ordinary prompt instead. `!fast` runs alone or with `on` or `off`. `!feedback` and `!fork` accept text after the command, and `!scheduled` accepts a channel mention or ID.
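These matching rules can be modeled in a few lines. The sketch below illustrates the rules on this page and isn't Claude Tag's actual parser: the `classify` function is hypothetical.

```python
from typing import Optional, Tuple

STANDALONE = {"!help", "!configure", "!restart", "!status", "!mute", "!unmute"}
FREE_TEXT = {"!feedback", "!fork"}
ONE_WORD = {"!scheduled", "!routines"}  # !routines is the earlier name


def classify(message: str) -> Optional[Tuple[str, str]]:
    """Hypothetical helper: return (command, argument), or None for a non-command."""
    words = message.split()
    if len(words) < 2 or words[0] != "@Claude":
        return None
    command, args = words[1], words[2:]

    if command in STANDALONE:
        matched = not args  # any extra word makes it an ordinary prompt
    elif command == "!fast":
        matched = args in ([], ["on"], ["off"])
    elif command in ONE_WORD:
        matched = len(args) <= 1  # two or more words make it an ordinary prompt
    else:
        matched = command in FREE_TEXT  # these accept any trailing text
    return (command, " ".join(args)) if matched else None


print(classify("@Claude !fast off"))        # ('!fast', 'off')
print(classify("@Claude !restart please"))  # None
```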

## See the commands available to you

```text wrap theme={null}
@Claude !help
```

Claude replies with the commands it understands in your workspace. The list can differ by workspace, since a command can be enabled for some workspaces and not others.

In a [Slack Connect channel](/docs/claude-tag/admins/restrict-access#slack-connect-channels), one shared with another company, only `!help`, `!mute`, `!unmute`, `!restart`, and `!fast` work, and people from the other company can use only `!help`.

## Get the link to configure a channel

```text wrap theme={null}
@Claude !configure
```

Run `!configure` in a channel, and Claude replies in the thread with a link to that channel's Configure page on claude.ai, the same page the **Configure** link in the footer of any Claude reply opens. On that page you [tailor how Claude works in the channel](/docs/claude-tag/users/good-habits#configure-claude-for-a-channel), for example by editing its channel instructions. A DM with Claude has no per-channel settings, so there Claude replies with a link to [Claude Tag admin settings](https://claude.ai/admin-settings/claude-tag) instead.

## Restart a stuck or wrong-context session

```text wrap theme={null}
@Claude !restart
```

Use this when a session is stuck, or when it's carrying context you don't want the next reply to build on. Claude archives the current session and starts a fresh one in its place.

Every thread Claude takes part in runs a session of its own, holding that one conversation. Some channels have one more session on top of the per-thread ones. That session belongs to the channel itself, and it's the session Claude works from at the channel's top level, outside any thread. When Claude [replies to a top-level message no one mentioned it in](/docs/claude-tag/users/when-claude-responds), the channel's session is the one replying.

Where you run `!restart` determines which session Claude replaces:

* **In a thread**, `!restart` replaces that thread's session. The fresh session rereads the thread, so it keeps what's in the messages and drops everything else the old one was carrying.
* **At a channel's top level**, `!restart` replaces the channel's session. The fresh session picks up from where the old one left off. In a channel without a session of its own, Claude restarts nothing and tells you so in a note only you can see.

Claude confirms once the replacement session is ready. If the restart can't complete, Claude tells you and you can run `!restart` again.

You need the same access to run `!restart` that you'd need to message the session directly; someone who can only observe a thread can't restart it.

## Check whether Claude is still working

```text wrap theme={null}
@Claude !status
```

Use this when Claude has gone quiet and you want to know whether it's still on the task before you follow up or [restart the session](#restart-a-stuck-or-wrong-context-session). Claude answers with a short note only you can see; the answer is never posted for others in the conversation. The note doesn't quote the conversation or say what Claude is working on. Checking doesn't interrupt work in progress or count as a new request.

The note opens with a heading that says whether it covers this thread, this channel, or this DM, then gives Claude's status there:

```text wrap theme={null}
Claude in this thread
I'm still working in this thread (started 6m ago).
• Muted: no (mute with `!mute`)
```

## Mute or unmute a thread

```text wrap theme={null}
@Claude !mute
```

Run `!mute` in a thread Claude is part of, and Claude stops replying there. Muting is per thread by design. Other threads, the channel's top level, [routine](/docs/claude-tag/users/proactivity) posts, and service notices are unaffected.

There's no channel-level mute. If you run `!mute` at a channel's top level, Claude posts this hint:

```text wrap theme={null}
:mute: Muting works per thread — reply `@Claude !mute` (or `!unmute`) inside the thread you mean.
```

To quiet unprompted replies across a whole channel, set its [**How Claude participates**](/docs/claude-tag/users/when-claude-responds#turn-automatic-replies-on-or-off) setting to **Only when @-mentioned**.

Unmute the same way:

```text wrap theme={null}
@Claude !unmute
```

A muted thread also unmutes when you @-mention Claude there with a request, so you don't need `!unmute` before asking something new. Checking on Claude with [`!status`](#check-whether-claude-is-still-working) leaves the thread muted.

You need the same access to mute or unmute a thread that you'd need to message Claude there.

### Thumbs-down button and muting

Some of Claude's replies carry a thumbs-up and a thumbs-down button for rating the reply. When someone selects the thumbs-down button, Claude mutes that thread and stops posting there. Claude then posts a notice in the thread that begins `:mute: Claude is muted in this thread`.

A 👎 emoji reaction on one of Claude's replies doesn't mute the thread.

To bring Claude back, send `@Claude !unmute` in the thread, or @-mention Claude there with your next request. To get a corrected answer, say in that mention what was wrong.
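Taken together, the muting rules behave like a two-state machine kept separately for each thread. The sketch below summarizes them; the event names other than the commands, and the `next_muted` function, are hypothetical labels for the actions described above.

```python
from functools import reduce

# Hypothetical event labels for the actions described on this page.
MUTES = {"!mute", "thumbs_down_button"}
UNMUTES = {"!unmute", "mention_with_request"}
NO_EFFECT = {"!status", "thumbs_down_reaction"}


def next_muted(muted: bool, event: str) -> bool:
    """Return whether one thread is muted after a single event in that thread."""
    if event in MUTES:
        return True
    if event in UNMUTES:
        return False
    if event in NO_EFFECT:
        return muted  # the state carries over unchanged
    raise ValueError(f"unknown event: {event}")


# Replay a thread's events in order, starting unmuted.
print(reduce(next_muted, ["thumbs_down_button", "!status"], False))  # True
print(reduce(next_muted, ["!mute", "mention_with_request"], False))  # False
```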

## Turn fast mode on or off

```text wrap theme={null}
@Claude !fast
@Claude !fast off
```

`!fast` turns on [fast mode](/docs/claude-tag/users/models#run-a-thread-in-fast-mode), which gives faster output at a higher cost per token. `!fast on` does the same, and `!fast off` returns to standard speed. Any other text after `!fast` makes the message an ordinary prompt.

Fast mode runs on Opus models, so `!fast` can change the session's model as well as its speed. The footer of each Claude reply names the model the session is on.

* **If the session is on an Opus model**, it stays on that model.
* **If the session is on another model, such as Sonnet**, Claude switches it to the newest Opus model [you can use](/docs/claude-tag/users/models#which-models-you-can-use). The session stays on that model after `!fast off`. To go back, [ask Claude to switch models](/docs/claude-tag/users/models#switch-the-model-in-a-thread).

In both cases, replies speed up only if that Opus version [supports fast mode](https://code.claude.com/docs/en/fast-mode).
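The model choice and the resulting speed can be sketched as one function. It assumes the usable models are listed newest first and that an Opus model can be recognized by name; `fast_on` and the model names are made up for illustration.

```python
from typing import List, Set, Tuple


def is_opus(model: str) -> bool:
    # Assumption: Opus models have "opus" in their name.
    return "opus" in model


def fast_on(current: str, usable: List[str], fast_capable: Set[str]) -> Tuple[str, bool]:
    """Hypothetical helper: return (session model, whether replies speed up)."""
    if is_opus(current):
        model = current  # an Opus session keeps its model
    else:
        # Assumption: `usable` is ordered newest first.
        # With no Opus model available, the session keeps its current model.
        model = next((m for m in usable if is_opus(m)), current)
    return model, is_opus(model) and model in fast_capable


usable = ["opus-new", "sonnet-x", "opus-old"]  # placeholder names, newest first
print(fast_on("sonnet-x", usable, {"opus-new"}))  # ('opus-new', True)
print(fast_on("opus-old", usable, {"opus-new"}))  # ('opus-old', False)
```

The second call shows the case that's easy to miss: a session already on an Opus version without fast mode isn't moved to a newer one, so its replies don't speed up.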

The command changes a different [session](/docs/claude-tag/concepts/glossary#session) depending on where you send it:

* **In a thread**, it changes that thread's session. In a channel thread Claude isn't part of yet, `!fast` starts the thread's session in fast mode and switches its model the same way, so your next request there runs fast from the start.
* **At a channel's top level**, it changes the channel's own session, the one Claude works from outside any thread. Thread sessions keep their speed. Claude's confirmation appears as a reply under your command. To turn fast mode off again, send `!fast off` at the top level, not in that reply thread.
* **In a direct message**, it works only inside a thread where Claude is already working.
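These placement rules can be sketched as a lookup from where you send the command to the session it affects. The place labels and `fast_target` are hypothetical, and the sketch assumes permissions and organization settings already allow fast mode.

```python
from typing import Optional


def fast_target(place: str, has_session: bool, turn_on: bool) -> Optional[str]:
    """Hypothetical helper: the session `!fast` changes, or None if it changes nothing.

    `has_session` says whether a session already runs at that place.
    Assumption: the sender has access and the organization allows fast mode.
    """
    if place == "channel_thread":
        if has_session:
            return "thread session"
        # `!fast` starts the thread's session; `!fast off` has nothing to switch.
        return "new thread session" if turn_on else None
    if place == "channel_top_level":
        return "channel session" if has_session else None
    if place == "dm_thread":
        return "thread session" if has_session else None
    return None  # for example, the top level of a DM


print(fast_target("channel_thread", has_session=False, turn_on=True))   # new thread session
print(fast_target("channel_thread", has_session=False, turn_on=False))  # None
```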

Claude confirms with a reply that everyone in the conversation can see. At a channel's top level, the reply says "channel" in place of "thread". When Claude switches the model, the reply also names the new model, as in this example:

```text wrap theme={null}
Fast mode is on for this thread. Switched to claude-opus-5-5, since the previous model has no fast mode.
```

If the session was on another model, such as Sonnet, and the reply says only `Fast mode is on for this thread.`, Claude couldn't switch the model. The session keeps its model, and replies on that model stay at standard speed. One cause is that no Opus model is among the models you can use.
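Reading the confirmation comes down to checking whether it names a new model. A minimal sketch, assuming the reply keeps the wording shown above and that Opus models have "opus" in their name; both function names and the `sonnet-x` model name are hypothetical.

```python
import re

# Assumption: the confirmation keeps the "Switched to <model>," wording shown above.
SWITCHED = re.compile(r"Switched to ([^\s,]+),")


def model_after(previous: str, reply: str) -> str:
    """Hypothetical helper: the model named in the reply, else the previous model."""
    match = SWITCHED.search(reply)
    return match.group(1) if match else previous


def switch_failed(previous: str, reply: str) -> bool:
    """True when fast mode was confirmed but the session is still not on Opus."""
    confirmed = reply.startswith("Fast mode is on")
    # Assumption: Opus models have "opus" in their name.
    return confirmed and "opus" not in model_after(previous, reply)


print(switch_failed("sonnet-x", "Fast mode is on for this thread."))  # True
```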

When Claude doesn't apply the command, its reply says why:

| Claude replies | What to do |
| :- | :- |
| `Fast mode isn't turned on for this organization. An organization owner can turn it on.` | Ask an Owner to [allow fast mode](/docs/claude-tag/admins/customize#allow-fast-mode) |
| `Fast mode can't be changed for organizations with restricted compliance settings.` | Work at standard speed. Your organization's compliance settings don't allow fast mode. |
| `Fast mode isn't available for this session.` | Run the command in a new thread. If Claude gives the same reply there, fast mode isn't available in this channel. |
| `Only a workspace member who can use Claude here can change fast mode.` | Ask a full member of the workspace who can message Claude in this channel to run the command |
| `No session is running in this channel.` | Run `!fast` in a thread. You ran it at the top level of a channel that has no session of its own. |
| `No session is running here, so there is nothing to switch.` | You ran `!fast off` in a thread where Claude has no session. If you turned fast mode on at the channel's top level, send `@Claude !fast off` at the top level too, not as a reply under Claude's confirmation. Otherwise do nothing, because a new session in the thread starts at standard speed. |
| `Sorry, I couldn't change fast mode. Please try again.` | Run the command again |

## Send feedback

```text wrap theme={null}
@Claude !feedback
```

`!feedback` opens a form in Slack for sending feedback on Claude Tag to the team that builds it, and shows a note on what the report includes. Add words after `!feedback` and Claude carries them into the form as a starting draft, which you can edit before submitting:

```text wrap theme={null}
@Claude !feedback the channel summary skipped the pinned thread
```

## List the routines in a channel

```text wrap theme={null}
@Claude !scheduled
```

Claude replies in the thread with the [routines](/docs/claude-tag/users/proactivity) set up in the channel: the scheduled jobs, watched channels, and other standing work it runs there. The list covers only that channel's routines.

* **For the current channel**, run `!scheduled` in that channel.
* **For another channel**, add the channel mention or its ID, as in `@Claude !scheduled #other-channel`. You need to be a member of that channel, and it must belong to your organization. Claude sends the list in a reply only you can see, so that channel's routines aren't posted for everyone in the channel where you asked.

If the single word after `!scheduled` isn't a channel mention or ID, Claude replies with how to use the command. Adding two or more words makes the message an ordinary prompt that starts a normal turn instead.

`!routines`, the command's earlier name, works the same way.
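The outcome depends on how many words follow the command and whether a single word names a channel. The sketch below is illustrative: `scheduled_outcome` and its return labels are hypothetical, the pattern for mentions and IDs is an assumption, and the membership and organization checks are left out.

```python
import re
from typing import List

# Assumption: a channel looks like "#name", "<#ID>" or "<#ID|name>", or a bare ID.
CHANNEL = re.compile(r"#[\w-]+|<#[A-Z0-9]+(\|[^>]*)?>|[CG][A-Z0-9]{8,}")


def scheduled_outcome(args: List[str]) -> str:
    """Hypothetical helper: what happens for the words after `!scheduled`."""
    if not args:
        return "list this channel in the thread"
    if len(args) > 1:
        return "ordinary prompt"
    if CHANNEL.fullmatch(args[0]):
        # Membership and organization checks are omitted from this sketch.
        return "list other channel privately"
    return "usage help"


print(scheduled_outcome(["#other-channel"]))  # list other channel privately
print(scheduled_outcome(["today"]))           # usage help
```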

## Fork a thread

```text wrap theme={null}
@Claude !fork <prompt>
@Claude !fork #channel <prompt>
```

Run `!fork` from inside a thread Claude is part of, and Claude continues that conversation in a new thread. Leave the channel out to start the new thread in the same channel, or name a channel to continue the conversation there. Use it when a discussion outgrows its thread: a bug report that turns out to belong in the owning team's channel, a request that another team should pick up, or a side question that deserves its own thread.

The fork starts a new thread in Slack and links the two threads together:

* **In the new thread's channel**, Claude posts a new top-level message that links back to the original thread and carries your prompt, then continues in the replies under it. The new conversation starts with the original thread as background, so nobody has to re-explain.
* **Back in the original thread**, Claude replies with a link to the new thread, so anyone following along can see where the conversation continued.

The prompt is required, and it kicks off the new thread: Claude starts working on it there right away.

To fork into another channel, pick it from Slack's `#` autocomplete so it arrives as a channel mention. The channel must be public, and both you and Claude must be members of it; invite Claude with `/invite @Claude` first if it isn't there yet. On Enterprise Grid, a public channel in another workspace of your grid also works when that workspace is paired to the same Claude organization, but a channel shared across workspaces doesn't.

`!fork` works from threads in public channels only. Threads in private channels, DMs, and group DMs can't be forked, since forking would carry the conversation to a different audience.

If the fork can't be set up, Claude replies with a note only you can see, and nothing is posted in either channel.
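The requirements for a fork can be collected into one checklist. This is a sketch under stated assumptions: the `Target` fields, `fork_blocker`, the reason strings, and the order of the checks are all hypothetical, and it treats any target shared across workspaces as ineligible.

```python
from dataclasses import dataclass
from typing import Optional


@dataclass(frozen=True)
class Target:  # hypothetical description of the channel named in the command
    public: bool = True
    user_is_member: bool = True
    claude_is_member: bool = True
    same_workspace: bool = True
    same_claude_org: bool = True  # matters for another workspace on Enterprise Grid
    shared_across_workspaces: bool = False


def fork_blocker(source_public: bool, claude_in_thread: bool, prompt: str,
                 target: Optional[Target] = None) -> Optional[str]:
    """Return the first unmet requirement, or None if the fork can proceed."""
    if not source_public:
        return "source thread is not in a public channel"
    if not claude_in_thread:
        return "Claude is not part of this thread"
    if not prompt.strip():
        return "prompt is required"
    if target is None:
        return None  # no channel named: fork within the same channel
    if not target.public:
        return "target channel is not public"
    if not (target.user_is_member and target.claude_is_member):
        return "you and Claude must both be members"
    # Assumption: any channel shared across workspaces is rejected.
    if target.shared_across_workspaces:
        return "target is shared across workspaces"
    if not target.same_workspace and not target.same_claude_org:
        return "target workspace is paired to a different organization"
    return None


print(fork_blocker(True, True, "triage this bug"))  # None
print(fork_blocker(True, True, ""))                 # prompt is required
```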

## Related resources

* [Set up routines](/docs/claude-tag/users/proactivity): the standing work `!scheduled` lists, and how to create, edit, or disable it
* [Control when Claude Tag responds](/docs/claude-tag/users/when-claude-responds): what makes Claude reply without any command or mention at all
* [Restrict where Claude Tag operates](/docs/claude-tag/admins/restrict-access): the admin controls that decide who can message Claude at all, including its commands