# Get started
Source: https://claude.com/docs/claude-tag/users/getting-started

Claude Tag works in your Slack channels. See how to check it's on, send your first message, what it can read, and why DMs work differently.

[Claude Tag](https://claude.com/product/tag) is Claude working in your Slack workspace. You hand it work by writing a message where Claude is, and Claude carries it out in that thread. An `@Claude` mention guarantees a response in a channel, but it isn't required everywhere: messages in one-to-one DMs, and in threads Claude is already part of, reach it without one. There's nothing for you to install or configure; if `@Claude` is in your channel, you can use it (unless your admin has [restricted who can invoke Claude](/docs/claude-tag/admins/restrict-access#restrict-who-can-use-claude)).

## When to tag Claude in a channel versus a DM

Where you tag Claude decides whose tools it uses and who sees the result.

* **Channel** for shared team work. The work happens in the open, so anything Claude does in the thread, including its checklist and results, is visible to everyone in the channel, and anyone can reply to steer the work. An admin sets what Claude can reach in each channel, and everyone who asks there gets the same access. By default you don't need a Claude account to tag Claude in a channel; the work bills to the organization. An admin can [restrict who can invoke Claude](/docs/claude-tag/admins/restrict-access#restrict-who-can-use-claude).
  * Example: `@Claude where are we on the launch checklist? Pull what's still open from this channel and #design-review.`
* **DM** for personal tasks. A one-to-one DM with Claude runs on your own claude.ai account with [your own connectors](/docs/connectors/getting-started). Every DM message reaches Claude without an @-mention. You can also DM Claude questions about getting started, like how to word a task or what to try first.
  * Example: `Pull my afternoon meetings from my calendar and draft a one-line prep note for each.`
* **Group DM** for shared work among a few people, without creating a channel. Claude uses the access an admin set for the workspace and the organization, and the work bills to the organization. See [Use Claude Tag in a group DM](/docs/claude-tag/users/group-dms).
  * Example: `@Claude draft a rollout checklist for the pricing page change.`

See [team channels and personal DMs](/docs/claude-tag/concepts/how-it-works#team-channels-and-personal-dms) for the full comparison.
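
The choice comes down to two questions: is the work shared, and does it belong in a channel? Here is a minimal sketch of that decision, restating the guidance in this section. The names `pick_surface` and `ACCESS` and the surface labels are hypothetical and aren't part of any Claude Tag or Slack API.

```python
# Hypothetical model of the guidance on this page; not a Claude Tag API.
# Whose access Claude uses in each place you can tag it.
ACCESS = {
    "channel": "set by an admin for the channel",
    "dm": "your own claude.ai account and connectors",
    "group_dm": "set by an admin for the workspace and organization",
}


def pick_surface(shared: bool, use_channel: bool = True) -> str:
    """Suggest where to tag Claude for a task."""
    if not shared:
        return "dm"  # personal tasks go to a one-to-one DM
    # Shared work goes to a channel, or to a group DM if you don't want one.
    return "channel" if use_channel else "group_dm"


surface = pick_surface(shared=True, use_channel=False)
print(surface, "->", ACCESS[surface])
```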

If your workspace previously used the earlier Claude in Slack app, see [how Claude Tag differs](/docs/claude-tag/admins/migrate-from-earlier) for what has changed.

## Add Claude to a channel

Claude only works in channels it's been added to. To add it, run:

```text wrap theme={null}
/invite @Claude
```

Run the command in the channel's message box. Slack rejects `/invite` sent from inside a thread.

Alternatively, mention `@Claude` in a message, and Slack prompts you to add it.

If Slack says "You don't have permission to invite people to this channel", the channel or workspace limits who can add people. In Slack, open **Channel details** → **Agents & apps** (called **Integrations** in some Slack versions), select **Add**, and pick **Claude**. Or ask someone who can add people to the channel to add Claude.

## Check that Claude is working

Mention `@Claude` in any channel where it's been added. In the Slack message box, send:

```text wrap theme={null}
@Claude what can you access from this channel?
```

A reply means Claude is running in that channel, and the answer tells you what it can reach.

### What you see when Claude first joins a channel

When a person first invites Claude to a channel, it posts a short intro on its own: it reads the channel's history and suggests a few tasks it could pick up. The intro doesn't post when a bot adds Claude, in org-shared channels, or in channels that already have memory.

The footer under each reply names the model that handled it. You can [choose a different model](/docs/claude-tag/users/models) yourself, and admins [set the default model for each channel](/docs/claude-tag/admins/customize#choose-the-model-for-a-scope). In a channel, the footer also has a **Configure** link; open it to [tailor how Claude works in this channel](/docs/claude-tag/users/good-habits#configure-claude-for-a-channel). Replies in DMs and in org-shared channels have no Configure link.

| If you see | It means | Do this |
| :- | :- | :- |
| Typing `@Claude` doesn't show **Claude** with an **APP** badge in the suggestion list | The Claude app isn't installed in your workspace | Ask your Slack admin to install the Claude app, and send them [the installation guide](/docs/claude-tag/admins/setup-overview#pair-your-slack-workspace) |
| The mention sends but Claude doesn't reply | Setup isn't finished for this channel | Ask your Claude organization admin to enable Claude Tag for this channel, and send them [the setup guide](/docs/claude-tag/admins/setup-overview) with the channel name |
| Claude replies "I couldn't find a Claude Code environment for your account" | Claude couldn't resolve an environment for this DM; one-to-one DMs run on your account rather than the organization's | Mention Claude again. If it keeps happening, see [I get an environment error in a DM](/docs/claude-tag/users/troubleshooting#i-get-an-environment-error-in-a-dm) |
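
A missing intro or **Configure** link doesn't always mean something is broken. This sketch restates the conditions from this section as two checks, assuming the listed exceptions are the only ones. The function and parameter names are hypothetical, not a Claude Tag API.

```python
# Hypothetical checks; they assume the exceptions on this page are the full list.

def posts_intro(added_by_bot: bool, org_shared: bool, has_memory: bool) -> bool:
    """True when Claude is expected to post an intro on first joining a channel."""
    return not (added_by_bot or org_shared or has_memory)


def has_configure_link(is_dm: bool, org_shared: bool) -> bool:
    """True when a reply's footer is expected to include the Configure link."""
    return not (is_dm or org_shared)


# A person invites Claude to a regular channel that already has memory.
print(posts_intro(added_by_bot=False, org_shared=False, has_memory=True))  # False
print(has_configure_link(is_dm=False, org_shared=False))  # True
```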

## Hand Claude a task

Every interaction has the same shape. You mention `@Claude` with a task, Claude works on it in the thread, and Claude posts the result there.

```text wrap theme={null}
@Claude learn what you can about my role from this workspace, then tell me three tasks you could take off my plate this week.
```

A working indicator appears at the bottom of the thread when Claude picks up the task, and Claude replies with results when it has them. A multi-step task also gets a checklist that Claude updates as it works. A quiet thread under the indicator means Claude is working, not stuck; long tasks can take a minute or more before the first reply. To interrupt Claude in a channel thread, select **Stop** on the indicator; a DM shows an "is thinking…" line with no **Stop** button.

Once Claude is in a thread, you don't need to @-mention it again; it reads every reply in that thread.

Review Claude's work before you use it, in proportion to what's at stake. You can skim a summary; anything that goes to a customer or changes a system needs a careful read. If a result needs checking, ask Claude to show its work in the same thread.

Tasks run in the cloud, so Claude keeps working after you close Slack.

If the thread looks idle, Claude is usually still working; see [how to read its progress](/docs/claude-tag/concepts/how-it-works#track-claude%E2%80%99s-progress).

## What Claude can see

After you've handed Claude a task, the first question is what it has to work with. The short version: it reads the thread you tagged it in, it can search your workspace's public channels, and anything beyond Slack depends on what your admin connected.

| What you give Claude | Can Claude read it? |
| :- | :- |
| Messages in this thread | Yes. Mentioning it mid-thread also gives it the thread's earlier messages |
| A file you attach (image, screenshot, PDF, or another type) | Yes, up to a size limit that depends on the file type. See [Files you attach](#files-you-attach) |
| Other public channels in your workspace | By searching only, the same way a person searches Slack; Claude can find a message by keyword but can't read a channel's full history unless it's been added there |
| Private channels and DMs | Only from inside them. Adding Claude to a private channel lets it work there, but the channel stays unreadable from any other channel or DM |
| A link you paste, like a Google Doc or a webpage | Yes, if your admin allowed that site for this channel or, for a file behind your own login, if you've [allowed Claude to use your connectors](/docs/claude-tag/concepts/personal-connectors). If neither applies, Claude tells you it can't reach the link |
| A Slack canvas | No |
| A message you edited after sending | Yes. Each edit sends Claude a note showing the text before and after the edit. An edit never starts a new task on its own, so to be sure a correction is picked up, say it in a new reply; see [Reply in the thread to steer](/docs/claude-tag/concepts/how-it-works#reply-in-the-thread-to-steer) |

The fastest way to find out for your channel is to ask: `@Claude can you read the doc I just linked?` gets you a yes or a "that site isn't allowed here."
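
The rows for other conversations and pasted links depend on several conditions, so here is a rough sketch of them as code. All names and return labels are hypothetical.

```python
# Hypothetical restatement of the table; not a Claude Tag API.

def other_conversation_access(is_public: bool, claude_added: bool) -> str:
    """What Claude can do with a conversation other than the one you asked in."""
    if not is_public:
        return "none"  # private channels and DMs are readable only from inside
    # Claude can't read a public channel's full history unless it's been added there.
    return "full history" if claude_added else "search only"


def can_open_link(site_allowed: bool, behind_your_login: bool,
                  connectors_allowed: bool) -> bool:
    """True if the admin allowed the site, or your connectors cover the file."""
    return site_allowed or (behind_your_login and connectors_allowed)


print(other_conversation_access(is_public=False, claude_added=True))  # none
print(can_open_link(site_allowed=False, behind_your_login=True,
                    connectors_allowed=True))  # True
```

The first call shows the easy case to miss: adding Claude to a private channel doesn't make that channel readable from anywhere else.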

### Files you attach

Claude reads images and PDFs directly. It puts any other file type in its working files and opens it from there when the task needs it. Claude accepts files within these limits:

* **Images**: up to about 3.75 MB each
* **PDFs**: up to 5 MB each
* **Other files** (spreadsheets, code, archives, documents): up to 100 MB each
* **Number of files**: up to 5 per message. Claude ignores any beyond the fifth.

Claude can't read an image or PDF over its limit and answers from the rest of your message. To hand Claude a larger image or PDF, resize the image, split the PDF, or paste the text.
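
If you want to check a batch of files before attaching them, a minimal sketch like this one applies the limits above. It assumes 1 MB means 1,000,000 bytes, treats the approximate image limit as exactly 3.75 MB, and uses an assumed list of image extensions. The function names and sample files are hypothetical.

```python
from pathlib import PurePath

MB = 1_000_000  # assumption: decimal megabytes
LIMITS = {"image": 3.75 * MB, "pdf": 5 * MB, "other": 100 * MB}
MAX_FILES = 5
# Assumption: an illustrative list of image extensions, not an official one.
IMAGE_SUFFIXES = {".png", ".jpg", ".jpeg", ".gif", ".webp"}


def file_kind(name: str) -> str:
    """Classify a file by extension (hypothetical helper)."""
    suffix = PurePath(name).suffix.lower()
    if suffix in IMAGE_SUFFIXES:
        return "image"
    return "pdf" if suffix == ".pdf" else "other"


def check_attachments(files: list[tuple[str, int]]) -> list[tuple[str, str]]:
    """Label each (name, size in bytes) pair as ok, too large, or ignored."""
    results = []
    for index, (name, size) in enumerate(files):
        if index >= MAX_FILES:
            status = "ignored"  # files beyond the fifth are skipped
        elif size > LIMITS[file_kind(name)]:
            status = "too large"
        else:
            status = "ok"
        results.append((name, status))
    return results


print(check_attachments([("chart.png", 4_000_000), ("spec.pdf", 2_000_000)]))
# [('chart.png', 'too large'), ('spec.pdf', 'ok')]
```

For real files, build each pair from a `pathlib.Path` as `(p.name, p.stat().st_size)`. Because the image limit is approximate, leave some margin for images close to it.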

> [!NOTE]
>
> Slack doesn't expose personal account settings (your sidebar, notification preferences, channel membership, or DMs between you and other people) to apps. If you want help organizing channels, paste or screenshot the list and Claude can propose a scheme you apply yourself.

### Which messages Claude reads

* An @-mention guarantees a response. Claude may also respond to a message that doesn't mention it when it judges a reply is warranted. When you mention it mid-thread, it receives the thread's root message and earlier replies for context; for details on that window, see [what Claude sees when you mention it](/docs/claude-tag/concepts/how-it-works#conversation-context).
* Once mentioned in a thread, Claude follows the rest of that thread and may reply without another mention.
* While working on a task, Claude can search the workspace's public channels by keyword, the same way a person searches Slack. It can't read a channel's full history unless it's been added there.

To quiet Claude in a thread or remove it from a channel, see [Control when Claude Tag responds](/docs/claude-tag/users/when-claude-responds).
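
The mention rules on this page can be summarized as a short lookup. This is a sketch that assumes default settings (nothing quieted or restricted); the function name and return labels are hypothetical.

```python
# Hypothetical summary of the mention rules; assumes default settings.

def what_to_expect(mentioned: bool, one_to_one_dm: bool,
                   thread_has_claude: bool) -> str:
    """Describe how Claude is expected to treat a message."""
    if mentioned:
        return "guaranteed response"
    if one_to_one_dm:
        return "reaches Claude"  # no @-mention needed in a one-to-one DM
    if thread_has_claude:
        return "read, may reply"  # Claude follows threads it was mentioned in
    return "may reply if warranted"  # left to Claude's judgment


print(what_to_expect(mentioned=False, one_to_one_dm=False,
                     thread_has_claude=True))  # read, may reply
```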

## Give Claude standing instructions

Set instructions for a channel by telling Claude there, the way you'd ask anyone on the team:

```text wrap theme={null}
@Claude remember for this channel: keep replies short, and always include a link to the source.
```

The instruction is saved to [channel memory](/docs/claude-tag/users/memory) and applies to everyone's threads in the channel. To verify it, ask `@Claude what do you remember about this channel?`

## Related resources

* [Use case library](/docs/claude-tag/users/use-cases): every shape of work, each with the prompts to paste
* [Good habits](/docs/claude-tag/users/good-habits): how to write tasks that finish
* [Set up routines](/docs/claude-tag/users/proactivity): once a task works, have Claude run it on its own schedule
* [Commands](/docs/claude-tag/users/commands): exact words starting with `!` that run a fixed action, like `!restart` for a stuck session
* [Personal connectors in channels](/docs/claude-tag/concepts/personal-connectors): how Claude can use your own claude.ai connectors for a task you hand it in a channel