# Good habits for working with Claude Tag
Source: https://claude.com/docs/claude-tag/users/good-habits

Name the outcome, give every task a definition of done, and pick the right channel. See how to write tasks Claude can finish and how to keep many threads reviewable.

Tasks should have a verifiable end state. Claude runs each one in its own thread, and a thread closes when someone can confirm the work is done. A task without that end state produces an open-ended report, and the thread stays open while you decide what to do with it.

The habits here are for anyone who tags Claude in from Slack.

## Work in the open

Claude is most useful when the work is somewhere the team can see, steer, and build on. A few mindsets make that the default rather than something you have to remember to do.

* **Work in public.** Assume everyone in the channel can read the thread, including its checklist and results. Anything your team writes down, like decisions, conventions, and postmortems, is context Claude can use. Knowledge that lives in DMs or was only said aloud is invisible to it. Put anything personal in a DM instead.
* **Share control.** Replying in a thread someone else started is how work moves. Redirect the approach, add what the requester didn't know, or pick up the result and run with it.
* **Grant broad access.** A channel with more connections (the tools an admin linked for this channel, like GitHub or Drive) produces more useful results, because Claude can combine more sources. The connections are scoped to the agent's identity, so granting them to a channel does not expose anyone's personal data.
* **Name the outcome.** Say what you want done and let Claude work out the steps. Give the task a [definition of done](#give-every-task-a-definition-of-done).
* **Tolerate the mess.** A first draft posted in the thread is more useful than a polished one in a DM.

### Mentioning people who aren't in the channel

Claude can't add anyone to a channel, and it doesn't decide whether a mentioned person is notified. Slack's prompt to invite or notify someone who isn't in the channel appears only for messages you type yourself; it never applies to messages Claude posts. Slack delivers Claude's mention the way it delivers any app-posted message. In a public channel, the person is notified in their Activity view even though they haven't joined. In a private channel, they aren't notified and can't see the message until someone invites them. If you want someone to follow a thread Claude is working in, invite them yourself.

### Mentioning a user group

Ask Claude to notify a user group, such as an on-call rotation. Claude mentions the group, and Slack notifies its members. If Claude writes the group's @handle as plain text instead of mentioning the group, Slack notifies no one, so ask Claude to notify the group rather than to include its handle.
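
A request along these lines asks for the mention itself rather than for the handle as text. It's a sketch: the group name `example-oncall` and the failed export are hypothetical placeholders.

```text wrap theme={null}
@Claude notify the example-oncall user group that the nightly export failed, and link this thread.
```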

If Claude replies with re-approval guidance instead of mentioning the group, your workspace's Claude app predates a Slack permission that group mentions need. Ask a Slack admin to re-approve the app, and send them [Slack app permissions](/docs/claude-tag/admins/troubleshooting#slack-app-permissions).

Claude never pings @channel, @here, or @everyone.

## Write tasks that close

The phrasing of a task determines whether it has a verifiable end state, what form the result takes, and how Claude responds while working on it.

### Name the outcome, not the activity

A task like "post the project status and tag me when it's up" has an end state Claude can verify; "look at this" does not, and invites an open-ended report. Put the verifiable outcome in the first sentence of the task.
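
One way to apply this is to rewrite an activity as an outcome. The pair here is a sketch, assuming a channel connected to CI and a hypothetical test named `example-checkout-test`. The first message names only an activity:

```text wrap theme={null}
@Claude look at example-checkout-test.
```

The second leads with a result that you and Claude can both check:

```text wrap theme={null}
@Claude post the cause of the intermittent failures in example-checkout-test, with a link to a failing run, and tag me when it's up.
```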

### How much detail to give

Claude [reads the thread you tag it in, can search the workspace's public channels, and works with the channel's connections](/docs/claude-tag/users/getting-started#what-claude-can-see). If the background for your task is already in a thread, channel, or connected tool, link to it and state the outcome you want in one sentence. You don't need to restate the background.

```text wrap theme={null}
@Claude take over the bug in the thread linked above. Fix it and open a draft PR.
```

When a mistake would be costly to undo, give Claude more detail. Write the detail as constraints: name the rules the change must respect, the checks that count as verification, and what the work must not touch.

```text wrap theme={null}
@Claude migrate the export config to the new schema. Hard rules: no behavior change, don't touch the billing module, and every old config key keeps working as an alias. Done means the full test suite passes, not only the export tests.
```

> [!WARNING]
>
> Constraints in a task steer Claude, but they don't prevent it from taking a specific action. Anything you type to Claude goes into its working context, where it can be forgotten or overridden. If there are actions Claude must not take, enforce those limits outside the conversation, with controls like repository permissions, branch protection rules, and required checks.

### Give every task a definition of done

Starting a thread costs one sentence. Closing it costs your attention, because you read the output, decide whether it's right, and reply.

Without a stated end condition, Claude can't declare the thread finished and you can't stop checking it. The end condition you write determines who can close the thread. The table below matches each kind of condition to who closes it.

| End condition | Who closes it | Example |
| :- | :- | :- |
| An objective check passes | Claude, on its own | "Done when CI is green" |
| You approve a prepared result | You, one click | "Draft the status memo and post it here for approval" |
| You choose between options | You, one word | "Research approaches A and B and recommend one" |
| No verifiable condition exists | No one | Reframe it as a question instead of a task |

Two refinements make the table work in practice:

* **The condition must be observable by Claude.** "Done when CI is green" requires access to CI. If the proof lives in a system the channel isn't connected to, change the condition to one you close yourself.
* **Spell out everything the condition includes.** "Babysit this PR until it merges" can produce a merge the moment approvals arrive, before open review comments are addressed. If the full condition is approvals present, comments resolved, and your final go-ahead, write all three into the task.
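
A fully spelled-out version of the babysitting task might read like this. It's a sketch, assuming the channel is connected to the repository and the pull request is already linked in the thread; the word "merge" is an arbitrary choice of go-ahead signal.

```text wrap theme={null}
@Claude babysit the PR linked above. Done means all three: the required approvals are present, every review comment is resolved, and I've replied "merge" in this thread. Don't merge before then.
```

The first two conditions are ones Claude can observe in the repository, and the third keeps the final step with you.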

For tasks Claude closes itself, ask it to attach proof, such as the source link, the chart, the test output, or the diff. With that proof, you can confirm the work without going through every step Claude took.
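
For example, a task could pair an objective check with the proof you want attached. This sketch assumes the channel can reach CI, and `example-date-parser` is a hypothetical test name.

```text wrap theme={null}
@Claude fix the failing example-date-parser test. Done when CI is green. When you finish, post the diff and a link to the passing run.
```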

For long-running work, make saving the deliverable somewhere durable part of the definition of done. Ask Claude to post the file to the thread, push the branch, or open the draft pull request as it goes. See [what survives between replies](/docs/claude-tag/concepts/how-it-works#what-survives-between-replies).
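
A long task might build those checkpoints into the request. This is a sketch, assuming a GitHub connection and a hypothetical repository named `example-docs`.

```text wrap theme={null}
@Claude fix the broken links in example-docs. Work on a branch, open a draft PR after the first batch of fixes, and push after every batch. Done means the PR lists each link you changed and each one you couldn't resolve.
```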

Calibrate over time. In a new channel, check everything Claude produces at first, then widen what it closes on its own as its output holds up under review.

### Say which decisions come back to you

Tell Claude which decisions it can make on its own and which ones it must bring to you before acting. If you don't, Claude judges each case itself. It may make a change you wanted to see first, or stop to ask so often that it spends most of the task waiting for your replies.

```text wrap theme={null}
@Claude update the retry logic the way this thread decided. Handle test failures and lint yourself. Come back to me before changing any public interface, and for anything you're not sure is in scope.
```

> [!WARNING]
>
> These instructions steer Claude, but they don't prevent it from deciding on its own. A decision that must come back to you needs an enforced control too, such as branch protection for merges.

Once you've seen and verified Claude's output over several tasks, you can let it make more decisions without checking in, the same way you widen [what it closes on its own](#give-every-task-a-definition-of-done).

### Specify the output format for anything recurring

A monitor or digest that runs on a schedule posts to the channel repeatedly, so spell out the shape you want each post to take. Say how long each item should be, which status legend to use, and what to leave out, so the channel can read every post at a glance.

```text wrap theme={null}
@Claude every 6 hours, check #alerts and post one line per item: 🔴 needs a person, 🟡 watch, 🟢 fine. Skip 🟢 unless something changed.
```

Once a post matches the format you want, you can also point at it directly: "use the format from your 9am post going forward."

### Steer Claude Tag explicitly

Claude adapts to instructions, but it won't guess preferences you haven't stated. Tell it how to behave in this channel and ask it to remember. That works in both directions, whether you want more structure or less noise:

```text wrap theme={null}
@Claude remember for this channel: always format reports as a table, and ask before posting anything longer than a screen.
```

```text wrap theme={null}
@Claude remember for this channel: keep replies to three sentences unless someone asks for detail.
```

Verify what stuck by asking what it remembers about the channel. See [What Claude Tag remembers](/docs/claude-tag/users/memory).
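
A plain question is one way to run that check. The wording here is only a suggestion, not a fixed command.

```text wrap theme={null}
@Claude what do you remember about this channel? List each instruction on its own line.
```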

## Work in the right place

Where you start a thread determines what Claude can reach, who else can pick the work up, and which standing conventions apply.

### Start a new thread for a new task

Each thread runs its own session, and the session carries the whole conversation into every reply. Keep follow-ups on the same task in the same thread, where Claude already has the context.

Start a new thread for each new task. The fresh session carries no earlier conversation, so it has its full capacity for the work. It also picks up any configuration changes made since the old thread began, and it keeps each piece of work reviewable on its own. A thread that accumulates many tasks eventually [grows past what one session can hold](/docs/claude-tag/users/troubleshooting#this-conversation-is-too-long-for-me-to-process).

To start several independent tasks from inside an existing thread, [ask Claude to open a thread for each](/docs/claude-tag/users/prompt-library#fan-out-work-across-threads). To continue the current discussion in a fresh thread, run [`!fork`](/docs/claude-tag/users/commands#fork-a-thread).
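
A fan-out request might look like this sketch, assuming three independent bugs are already linked in the current thread. The wording is illustrative, not a fixed command.

```text wrap theme={null}
@Claude open a separate thread for each of the three bugs linked above. In each thread, done means a draft PR with the fix and passing tests.
```

Stating the end condition once gives every new thread its own definition of done.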

### Pick the right surface

Channel access belongs to the channel, and access in a one-to-one DM belongs to you. A channel can also be yours alone. Create one with just you and Claude in it, and it works the same way a team channel does. The table compares the three surfaces. For a group DM, see [Use Claude Tag in a group DM](/docs/claude-tag/users/group-dms).

| | A team channel | Your own channel | A one-to-one DM |
| :- | :- | :- | :- |
| Access | The channel's connections, set by an admin | The channel's connections, set by an admin | Your own claude.ai connectors |
| Memory | Channel memory the team builds | Channel memory you build | Outside channel and workspace memory |
| Who sees the work | Everyone in the channel | You, plus anyone you invite | You |
| Billing | The organization | The organization | Your seat |
| Best for | Shared work the team should see and steer | Your own questions, digests, and follow-ups, kept where a teammate can pick them up | Personal tasks on your own connections, or data that shouldn't run through a shared channel connection |

[Routines](/docs/claude-tag/users/proactivity) belong to a channel too. You set standing work up in the channel where it should post, and it runs with that channel's connections. [Work from your own channel](/docs/claude-tag/users/use-cases/your-own-channel) shows what a channel of your own is good for.
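
For instance, a message like this one, sent in the channel that should receive the digest, asks for standing work there. It's a sketch that assumes the channel has a GitHub connection; `example-api` is a hypothetical repository.

```text wrap theme={null}
@Claude every Monday at 9am, post the pull requests merged in example-api last week to this channel, one line each.
```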

A DM can still answer questions about a public channel when the answer should stay private. Name the channel in the DM, as in `summarize the last week of #product-feedback`. Claude's Slack search covers the same public channels in this workspace from a DM as from a channel, so a DM's advantage is a private answer, not broader reach. Workspace search is unavailable in [channels that include guests](/docs/claude-tag/admins/restrict-access#restrict-guest-channels), so ask from a DM or from a channel without guests.

To read a public channel's full history, rather than only what search finds, Claude must be a member of that channel. If Claude says it can't read a public channel, run `/invite @Claude` from inside that channel to add it.

Claude can also post into other public channels, and the rules depend on where you ask. See [What Claude can do in other channels](/docs/claude-tag/concepts/how-it-works#what-claude-can-do-in-other-channels).

A private channel is readable only from inside it. Inviting Claude lets it work in that channel, but Claude can't read the private channel's messages from any other channel or DM. To ask about a private channel, ask in that channel.

Claude can't post into a channel in a different workspace. In a [Slack Connect channel](/docs/claude-tag/admins/restrict-access#slack-connect-channels), one shared with another company, Claude answers only if an Owner or a Claude Tag admin has turned it on there, and then with [limited access](/docs/claude-tag/admins/restrict-access#what-access-claude-has-in-a-slack-connect-channel).

When more than one surface would work, prefer a channel. Work that happens there compounds, because Claude can draw on it in later threads and teammates can find it, redirect it, or build on it.

If Claude says it can't reach something in a channel, the channel likely wasn't granted that access. See [How agent identity works](/docs/claude-tag/concepts/agent-identity).

### Teach Claude something that sticks

When Claude gets something wrong, or learns something worth keeping, where you put the fix decides who else benefits and whether you can do it yourself.

| You want Claude to know | Put it in | Who can write it | Reaches |
| :- | :- | :- | :- |
| How this channel should behave: format, tone, when to respond | [**Channel memory**](/docs/claude-tag/users/memory) (say it and ask Claude to remember) | Anyone in the channel | This channel; the whole workspace only if Claude saves it as a workspace note from a public channel |
| Conventions and setup for one repository: file layout, PR labels, dependencies to install | **`CLAUDE.md`** at the repo root ([loaded when the repo is](/docs/claude-tag/admins/configure-github#what-loads-from-a-repository)) | Anyone with repo write | Any session that works in that repo, from any channel |
| Standing rules for this channel that outrank memory | The [**Configure** page](#configure-claude-for-a-channel), in the **Channel instructions** field | Channel members, unless an admin has [restricted it](/docs/claude-tag/admins/attach-to-scope#restrict-who-can-set-channel-instructions) | This channel |
| How to use a tool correctly, or follow a specific process, org-wide | [**A skill**](/docs/claude-tag/admins/skills-repo) in your org's plugin marketplace | An organization Owner adds it; anyone can ask Claude to open a PR proposing the change | Every workspace and channel it's added to |
| Standing rules across many channels | [**Workspace instructions** or **Slack instructions**](/docs/claude-tag/admins/attach-to-scope#add-custom-instructions) in Claude Tag admin settings | An organization Owner, or a [Claude Tag admin](/docs/claude-tag/admins/restrict-access#delegate-claude-tag-administration) for a workspace | Every channel in that workspace, or in all of Slack |

The first three are yours to write, subject to the permissions in the table. The last two go through an Owner or admin, but you can still ask Claude to draft a skill change as a pull request for an admin to review:

```text wrap theme={null}
@Claude that worked. Open a PR to the skills repo so this query pattern is part of the Datadog skill.
```

See [the admin guide to a skills repository](/docs/claude-tag/admins/skills-repo) for what that setup gives you.

A `CLAUDE.md` carries setup as well as conventions. Sessions run in a sandbox with a standard set of preinstalled tools. If the repository needs more, such as a language runtime or a database client, put the install commands in `CLAUDE.md`, and Claude [runs them when its work needs them](/docs/claude-tag/admins/configure-github#install-project-dependencies).
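
A minimal `CLAUDE.md` that covers both might look like this sketch. The section names, paths, and label are hypothetical, and the install command is for a Node.js project, so adjust them to your repository.

```text wrap theme={null}
# CLAUDE.md

## Setup
<!-- A Node.js project with a committed lockfile. -->
- Install dependencies: `npm ci`

## Conventions
<!-- Hypothetical layout and label for this example. -->
- Source lives in `src/` and tests live in `test/`.
- Add the `example-area` label to every pull request.
```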

A `CLAUDE.md` is guidance; a required status check is a gate. If a pull request must carry a label or pass a check, make that a repository rule rather than a memory note or a skill. The same goes for review: to require an approval from someone other than the person who asked Claude for the change, see [Require a second approval on Claude's pull requests](/docs/claude-tag/admins/configure-github#require-a-second-approval-on-claude%E2%80%99s-pull-requests).
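
As a sketch of what a gate can look like, these are options in a GitHub branch protection rule. The branch name `main` is an assumption, and both check names are hypothetical jobs your CI would need to define.

```text wrap theme={null}
Branch name pattern: main (assumed default branch)

[x] Require a pull request before merging
    [x] Require approvals: 1
[x] Require status checks to pass before merging
    example-tests (hypothetical CI job)
    example-label-check (hypothetical CI job that fails when the label is missing)
[x] Require conversation resolution before merging
```

GitHub evaluates these rules at merge time, so they don't depend on what Claude remembers from the conversation.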

### Configure Claude for a channel

The **Configure** link in the footer of any Claude reply in a channel opens a page where you tailor how Claude behaves in that channel. You can also send [`@Claude !configure`](/docs/claude-tag/users/commands#get-the-link-to-configure-a-channel) in the channel, and Claude replies with a link to the same page. The page is on claude.ai, so you need to be signed in to your Claude organization to edit it, and an admin can [restrict editing](/docs/claude-tag/admins/attach-to-scope#restrict-who-can-set-channel-instructions) so the page is read-only for members.

**How Claude participates** on that page controls whether Claude replies in the channel without an @-mention. See [Turn automatic replies on or off](/docs/claude-tag/users/when-claude-responds#turn-automatic-replies-on-or-off) for what the setting does and the other places you can change it.

Use the **Channel instructions** field on that page to write standing guidance Claude reads in every new session in the channel: the channel's purpose, its conventions, the tone replies should take, and anything Claude should do or avoid there. Channel instructions outrank channel memory and sit alongside any instructions an admin has set for the workspace or organization. Save the field and the change applies to new sessions started in the channel.
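
Instructions for a project channel might cover those four points as in this sketch. The project name `example-billing` and every rule in it are hypothetical.

```text wrap theme={null}
Purpose: this channel tracks the example-billing migration.
Conventions: one thread per task. Link the pull request in the first reply that has one.
Tone: brief and direct. Lead with the result, then the evidence.
Do: attach test output when you report a fix.
Avoid: posting customer names or account details.
```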

The page's **Tools and access** tab shows **Connections**, the services Claude can reach from this channel, along with any allowed domains. You can see those lists but not change them on this page. The same tab's **Plugins** card lists the channel's plugins, and you can add plugins there unless an admin has restricted editing to admins. If you've been made a [channel manager](/docs/claude-tag/admins/restrict-access#delegate-channel-setup-to-channel-managers) for the channel, the tab also has **Access bundles** and **GitHub repositories** cards you can edit.

## Keep thread count and review rate matched

Claude runs as many threads as you start. Your capacity to review them doesn't scale the same way, because every thread that needs your judgment routes through you serially. Three conventions keep the queue manageable:

* **One channel per project.** Threads and the project's working context stay in one place, and a glance at the channel shows the project's state.
* **Batch your reviews.** Reviewing several threads in one sitting costs less than reviewing the same number spread across the day, because each return is a context reload.
* **Mark closed threads.** React with ✅ to any thread you consider done, and tell your digest routine to skip those threads.
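
One routine can support both batching and marking. This sketch assumes a single daily review session; the 4pm time and the one-line format are arbitrary choices.

```text wrap theme={null}
@Claude every weekday at 4pm, post one line for each thread in this channel that's waiting on my review, with a link and the decision you need. Skip threads marked ✅.
```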

## Related resources

* [Use case library](/docs/claude-tag/users/use-cases): the full setups these habits make reliable
* [What Claude Tag remembers](/docs/claude-tag/users/memory): make corrections stick