# Use Claude Tag in a group DM
Source: https://claude.com/docs/claude-tag/users/group-dms

Add Claude to a Slack group DM to share a task with a few people. See whose access and billing apply, when Claude replies, and what differs from a channel.

A group DM is a Slack direct message among several people. When Claude is in a group DM, a few people can share a task with it without creating a channel.

If Claude answers your mention with "Group DMs aren't supported yet. Try a channel or a 1:1 DM instead.", see [the causes of that reply](/docs/claude-tag/users/troubleshooting#group-dms-aren%E2%80%99t-supported-yet).

This page is for Slack members. It covers how to add Claude, what Claude can reach, when it replies, how to make it quieter, what differs from a channel, and what to do when Claude doesn't answer. If you administer Claude for your organization, see [the settings that apply to group DMs](/docs/claude-tag/admins/restrict-access#group-dms).

## Add Claude to a group DM

Add Claude as one of the people when you start the group DM. Then mention `@Claude` with your request.

```text wrap theme={null}
@Claude draft a rollout checklist for the pricing page change.
```

Claude replies in a thread under your message.

An admin decides [who can use Claude](/docs/claude-tag/admins/restrict-access#restrict-who-can-use-claude), and that choice covers group DMs as well as channels.

## Access and billing in a group DM

In a group DM, Claude acts with [its own service accounts](/docs/claude-tag/concepts/agent-identity). If you've connected a Claude account, a one-to-one DM with Claude runs on [your own account](/docs/claude-tag/concepts/agent-identity#direct-message-channels) instead.

* **Access.** Claude uses the connections, instructions, and repositories an admin set for the workspace and the organization. A connection an admin attached to one channel doesn't apply.
* **Billing.** The work bills to your organization, not to your seat.
* **Your own connectors.** If [personal connectors in channels](/docs/claude-tag/concepts/personal-connectors) are on for your organization, Claude can use the connectors on your claude.ai account for a task you request, after you allow it. Only your own requests use them.
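
The access rules above can be sketched as a small model of which connections a task can use. This is an illustration, not a Claude Tag API: `Setup`, `connections_for_task`, and the connection and member names are hypothetical, and combining workspace and organization connections as a simple union is an assumption.

```python
# Illustrative model only: all names are hypothetical, not a Claude Tag API.
from dataclasses import dataclass


@dataclass
class Setup:
    org: set[str]                    # connections set for the organization
    workspace: set[str]              # connections set for the workspace
    by_channel: dict[str, set[str]]  # connections attached to one channel
    personal: dict[str, set[str]]    # each member's claude.ai connectors
    personal_connectors_on: bool     # organization-level setting


def connections_for_task(setup: Setup, requester: str, allowed: bool) -> set[str]:
    """Return the connections a task in a group DM can use."""
    # Assumption: organization and workspace connections combine as a union.
    # by_channel is never read, because channel connections don't apply here.
    usable = setup.org | setup.workspace
    if setup.personal_connectors_on and allowed:
        # Only the requester's own connectors are added.
        usable |= setup.personal.get(requester, set())
    return usable


setup = Setup(
    org={"wiki"},
    workspace={"tracker"},
    by_channel={"pricing": {"billing-db"}},
    personal={"ana": {"calendar"}},
    personal_connectors_on=True,
)
print(sorted(connections_for_task(setup, "ana", allowed=True)))
# ['calendar', 'tracker', 'wiki']
print(sorted(connections_for_task(setup, "ben", allowed=True)))
# ['tracker', 'wiki']
```

In this sketch, Ben's request never reaches Ana's calendar, and neither request reaches the connection attached to the `pricing` channel.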

## When Claude replies in a group DM

In a group DM, Claude reads top-level messages, including ones that don't mention it. What happens next depends on where you post and whether you mention it:

* **You mention `@Claude` at the top level.** Claude replies in a thread under your message.
* **You reply in a thread that started with an `@Claude` mention.** Your reply reaches Claude without another mention.
* **You post at the top level without a mention.** Claude decides whether to reply.
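
The three cases above can be written as a short decision function. It's a minimal sketch of the rules as listed, not Claude's actual logic: `outcome`, its parameters, and its return strings are hypothetical, and any case the list doesn't cover is reported as such instead of guessed.

```python
# Illustrative model only: names and return values are hypothetical.
def outcome(top_level: bool, mentions_claude: bool,
            thread_began_with_mention: bool = False) -> str:
    """Describe what happens to a message in a group DM that includes Claude."""
    if top_level:
        # A mention gets a threaded reply; otherwise Claude chooses.
        return "replies in thread" if mentions_claude else "Claude decides"
    if thread_began_with_mention:
        # A follow-up in this thread needs no new mention.
        return "reaches Claude"
    # The listed rules don't describe other threads.
    return "not covered"


print(outcome(top_level=True, mentions_claude=True))   # replies in thread
print(outcome(top_level=True, mentions_claude=False))  # Claude decides
print(outcome(top_level=False, mentions_claude=False,
              thread_began_with_mention=True))         # reaches Claude
```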

## Make Claude quieter in a group DM

Claude replies to some top-level messages that don't mention it. To hear from it less, you can have Claude reply only when someone mentions it, or mute it in one thread.

### Quiet Claude in the whole group DM

Ask Claude to reply only when someone mentions it. Claude posts a card to confirm the change, which applies to everyone in the group DM. The person who selects **Confirm** needs a connected Claude account in your organization and can't be a Slack guest.

Claude can't make the change in these cases:

* **Channel-only access.** A guest is in the group DM, and Claude runs there with [channel-only access](/docs/claude-tag/admins/restrict-access#how-channel-only-works).
* **Blocked member edits.** An admin set [**Channel member edits**](/docs/claude-tag/admins/attach-to-scope#restrict-who-can-set-channel-instructions) to **Block** for the workspace or the organization.
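
Two separate checks are at work here: whether Claude can make the change at all, and whether a given person can confirm it. The sketch below keeps them apart. The function and parameter names are hypothetical stand-ins for the settings described above, not a Claude Tag API.

```python
# Illustrative model only: function and parameter names are hypothetical.
def claude_can_change(has_guest: bool, channel_only_access: bool,
                      member_edits_blocked: bool) -> bool:
    """Check the group DM and admin settings."""
    if has_guest and channel_only_access:
        return False  # a guest is present and access is channel-only
    if member_edits_blocked:
        return False  # Channel member edits is set to Block
    return True


def person_can_confirm(connected_in_org: bool, is_guest: bool) -> bool:
    """Check the person who selects Confirm."""
    return connected_in_org and not is_guest


print(claude_can_change(has_guest=True, channel_only_access=True,
                        member_edits_blocked=False))             # False
print(person_can_confirm(connected_in_org=True, is_guest=False))  # True
```

In this model, an eligible member still can't quiet Claude when the first check fails.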

**1. Ask Claude**

Mention `@Claude` at the top level of the group DM and ask it to reply only to mentions.

```text wrap theme={null}
@Claude only reply here when someone mentions you.
```

Claude posts a card in the thread under your message, with **Confirm** and **Cancel** buttons.

**2. Confirm the change**

Select **Confirm** within 30 minutes. The card changes to a line that names the person who confirmed and says Claude now replies only when @mentioned.

After the change, Claude still answers a mention, and it still reads replies in a thread that started with an `@Claude` mention.

To let Claude reply without a mention again, mention `@Claude` and ask it to switch back.

```text wrap theme={null}
@Claude go back to replying here without a mention.
```

Claude posts a new card. Select **Confirm** on that card.
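
The ask-and-confirm flow can be sketched as one setting for the whole group DM that changes only when a card is confirmed in time. `GroupDM`, `Card`, and `confirm` are hypothetical names. The card that makes Claude reply only to mentions has to be confirmed within 30 minutes, so the sketch applies that window to it.

```python
# Illustrative model only: names are hypothetical, not a Claude Tag API.
from dataclasses import dataclass
from datetime import datetime, timedelta

# Select Confirm on the mentions-only card within 30 minutes.
CONFIRM_WINDOW = timedelta(minutes=30)


@dataclass
class GroupDM:
    mentions_only: bool = False  # one setting shared by everyone


@dataclass
class Card:
    posted_at: datetime
    mentions_only: bool  # the value this card proposes


def confirm(dm: GroupDM, card: Card, now: datetime) -> bool:
    """Apply the card's value if it's confirmed inside the window."""
    if now - card.posted_at > CONFIRM_WINDOW:
        return False  # outside the 30-minute window
    dm.mentions_only = card.mentions_only
    return True


dm = GroupDM()
start = datetime(2025, 1, 6, 9, 0)  # arbitrary example time
quiet = Card(posted_at=start, mentions_only=True)
print(confirm(dm, quiet, start + timedelta(minutes=10)), dm.mentions_only)
# True True
other = GroupDM()
late = Card(posted_at=start + timedelta(hours=1), mentions_only=True)
print(confirm(other, late, start + timedelta(hours=2)), other.mentions_only)
# False False
```

The second card is confirmed an hour after it was posted, so the sketch leaves that group DM's setting unchanged.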

### Quiet Claude in one thread of a group DM

In a thread that started with an `@Claude` mention, send [`@Claude !mute`](/docs/claude-tag/users/commands#mute-or-unmute-a-thread). `!mute` works on one thread at a time.
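
To show the scope of `!mute`, the sketch below tracks it per thread instead of per group DM. The `MuteState` class and the thread names are hypothetical, and the sketch models only which threads are muted, not how Claude behaves in them.

```python
# Illustrative model only: MuteState and the thread names are hypothetical.
class MuteState:
    def __init__(self) -> None:
        self._muted: set[str] = set()  # threads where !mute was sent

    def mute(self, thread: str) -> None:
        self._muted.add(thread)  # affects only this thread

    def is_muted(self, thread: str) -> bool:
        return thread in self._muted


state = MuteState()
state.mute("rollout-checklist")
print(state.is_muted("rollout-checklist"))  # True
print(state.is_muted("pricing-copy"))       # False
```

To quiet a second thread, send `@Claude !mute` in that thread too.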

## Differences between a group DM and a channel

Working with Claude in a group DM differs from working with it in a channel in these ways:

* **Settings.** A group DM has no [Configure page](/docs/claude-tag/users/good-habits#configure-claude-for-a-channel), so you can't give it its own instructions or connections.
* **Memory.** Claude keeps notes for the group DM and reads only those notes there. It doesn't read or add to the [workspace notes](/docs/claude-tag/users/memory#channel-and-workspace-memory).
* **Routines.** A [routine](/docs/claude-tag/users/proactivity) you set up in a group DM posts its output in that group DM only.
* **Other channels.** Claude can't post, reply, or react outside the group DM. [What Claude can do in other channels](/docs/claude-tag/concepts/how-it-works#what-claude-can-do-in-other-channels) covers what it can read.
* **Forking.** You can't [fork a thread](/docs/claude-tag/users/commands#fork-a-thread) from a group DM.

## When Claude doesn't answer in a group DM

When you mention `@Claude` at the top level of a group DM and Claude can't answer, you usually see one of these outcomes.

| What you see | Why Claude can't answer | What to do |
| :- | :- | :- |
| "Group DMs aren't supported yet. Try a channel or a 1:1 DM instead." | The people in the group DM, or the way Slack shares it, keep Claude from answering | See [Group DMs aren't supported yet](/docs/claude-tag/users/troubleshooting#group-dms-aren%E2%80%99t-supported-yet) |
| "Your Claude admin has disabled sending direct messages to Claude." | An admin turned off direct messages, which covers group DMs too | Ask in a channel, or ask your admin about turning direct messages on |
| "Claude doesn't respond in channels that include guests." | The group DM includes a Slack guest, and your admin's guest setting keeps Claude from replying | Start a group DM without the guest, or ask your admin about the guest setting |
| "Claude is disabled in this channel." | An admin turned Claude off for the workspace | Ask your admin about turning Claude on for the workspace |
| "This workspace only lets people with a connected Claude account work with me." Only you can see this notice | An admin restricted who can use Claude | Connect your Claude account, then send your message again |
| No reply and no notice | Claude isn't in the group DM | Start a new group DM that includes Claude |
| No reply and no notice | Your workspace uses the [earlier Claude in Slack](/docs/claude-tag/admins/migrate-from-earlier) | Ask your admin to move your workspace to Claude Tag |
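
The table reads as a lookup from notice to next step, with two possible causes when there's no notice at all. A minimal sketch follows, assuming each notice starts with the wording shown above. `NEXT_STEP` and `next_steps` are hypothetical names, and the steps are shortened from the table.

```python
# Illustrative lookup only: NEXT_STEP and next_steps are hypothetical names.
NEXT_STEP = {
    "Group DMs aren't supported yet": "See the troubleshooting page",
    "Your Claude admin has disabled": "Ask in a channel, or ask your admin",
    "Claude doesn't respond in channels that include guests":
        "Start a group DM without the guest, or ask your admin",
    "Claude is disabled in this channel": "Ask your admin to turn Claude on",
    "This workspace only lets people": "Connect your account, then resend",
}


def next_steps(notice: str) -> list[str]:
    """Return what to try; pass an empty string when there's no notice."""
    if not notice:
        # Silence has two listed causes, so return a step for each.
        return ["Start a new group DM that includes Claude",
                "Ask your admin to move your workspace to Claude Tag"]
    # Assumption: the notice starts with the wording in the table.
    return [step for start, step in NEXT_STEP.items() if notice.startswith(start)]


print(next_steps("Claude is disabled in this channel."))
# ['Ask your admin to turn Claude on']
print(len(next_steps("")))  # 2
```

A notice the table doesn't list returns an empty list.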

## Related resources

* [Get started with Claude Tag](/docs/claude-tag/users/getting-started): choose between a channel, a group DM, and a one-to-one DM
* [Control when Claude Tag responds](/docs/claude-tag/users/when-claude-responds): what makes Claude reply without an @-mention
* [How agent identity works](/docs/claude-tag/concepts/agent-identity): whose accounts Claude acts with in each place