# What Claude Tag remembers
Source: https://claude.com/docs/claude-tag/users/memory

Claude Tag memory belongs to the channel, not to you. See what each channel keeps, which notes are shared across the workspace, and how to check or correct them.

Claude keeps memory by channel. Each channel, public or private, has its own notes, and channel memory isn't organized by person. From a public channel Claude can also save workspace notes, which it reads in every channel in the workspace. In a one-to-one direct message, Claude keeps separate notes for its conversation with you; see [Channel and workspace memory](#channel-and-workspace-memory).

Memory comes from three sources:

* **You tell Claude.** Say "remember for this channel: reports go out as tables" and it saves the instruction. To save details from a document, [attach the file](/docs/claude-tag/users/getting-started#files-you-attach) and name what to remember. Claude saves those details, not the file.
* **Claude saves facts on its own.** While working, it keeps notes on things such as decisions the channel made.
* **Claude can read past sessions.** Ask it to look back, and it lists earlier sessions in the channel and reads their transcripts. It can't run a full-text search across them, so name a timeframe or topic.
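
To see why naming a timeframe helps with past sessions, here is a minimal sketch of a list-then-read lookup. It is a mental model, not Claude Tag's implementation: the `Session` type, its fields, the `look_back` helper, and the sample sessions are all hypothetical.

```python
from dataclasses import dataclass
from datetime import date


# Hypothetical record; assumes each session has a date and a transcript.
@dataclass
class Session:
    day: date
    transcript: str


def look_back(sessions: list[Session], start: date, end: date) -> list[str]:
    """Hypothetical helper: narrow the session list by date, then read."""
    # There is no search over transcript text, so the timeframe
    # decides which transcripts get read.
    return [s.transcript for s in sessions if start <= s.day <= end]


sessions = [
    Session(date(2025, 3, 3), "picked a schema"),
    Session(date(2025, 3, 12), "agreed on table reports"),
    Session(date(2025, 4, 1), "renamed the pipeline"),
]

found = look_back(sessions, date(2025, 3, 10), date(2025, 3, 16))
print(found)  # ['agreed on table reports']
```

In this model, a narrower range means fewer transcripts to read before reaching the one you meant.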

## Channel and workspace memory

Claude keeps two kinds of notes in a workspace. Channel notes hold what applies to one channel, such as its conventions, who owns what, and decisions made there, and Claude reads them while working in that channel. Workspace notes hold what applies across the workspace, such as organization-wide conventions. Claude can add to the workspace notes from any public channel, and it reads them in every channel in the workspace, private channels included.

A convention Claude saved as a workspace note while working in #data-eng is available when you ask in #analytics. A note it kept for #data-eng itself stays in #data-eng's channel notes.

Reading and saving follow different rules depending on where Claude is working:

| Where Claude is working | Reads from | Saves to |
| :- | :- | :- |
| Public channel | That channel's notes and the workspace notes | That channel's notes, or the workspace notes for something that applies across the workspace |
| Private channel | That channel's notes, plus the workspace notes (read-only) | That channel's notes only |
| Group DM | That group DM's notes only | That group DM's notes only |
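
The table can be sketched as two small rules, one for reading and one for saving. This is an illustrative model of the behavior described here, not a Claude Tag API: `Place`, `WORKSPACE`, the helper functions, and the sample notes are hypothetical.

```python
from enum import Enum


# All names below are hypothetical and only model the table.
class Place(Enum):
    PUBLIC = "public channel"
    PRIVATE = "private channel"
    GROUP_DM = "group DM"


WORKSPACE = "workspace"  # key for the shared workspace notes
notes: dict[str, list[str]] = {}


def readable(place: Place, name: str) -> set[str]:
    # Group DMs read only their own notes; channels also read workspace notes.
    return {name} if place is Place.GROUP_DM else {name, WORKSPACE}


def writable(place: Place, name: str) -> set[str]:
    # Only public channels can save to the workspace notes.
    return {name, WORKSPACE} if place is Place.PUBLIC else {name}


def save(place: Place, name: str, target: str, text: str) -> None:
    if target not in writable(place, name):
        raise PermissionError(f"a {place.value} can't save to {target}")
    notes.setdefault(target, []).append(text)


def recall(place: Place, name: str) -> list[str]:
    # Sort the keys so the order of the result is stable.
    return [n for key in sorted(readable(place, name)) for n in notes.get(key, [])]


save(Place.PUBLIC, "#data-eng", WORKSPACE, "dates use ISO 8601")
save(Place.PUBLIC, "#data-eng", "#data-eng", "reports go out as tables")
print(recall(Place.PUBLIC, "#analytics"))  # ['dates use ISO 8601']
```

In the sketch, #analytics sees the workspace note but not the note kept for #data-eng, and a private channel can read the workspace notes without being able to add to them.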

Other workspaces stay separate. One-to-one direct messages stay separate too. Claude keeps notes for each one-to-one direct-message conversation, stored with the workspace rather than with your Claude account. Those notes are deleted when an Owner [disconnects the workspace](/docs/claude-tag/admins/workspaces#revoke-a-pairing), not when you disconnect your own Claude account in Slack.
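
A small sketch shows why the two kinds of disconnect have different effects on direct-message notes. It assumes notes are keyed by workspace and conversation; the data layout, function names, and sample values are hypothetical.

```python
# Hypothetical layout: DM notes are keyed by (workspace, conversation),
# so they belong to the workspace rather than to a Claude account.
dm_notes = {
    ("acme", "dm-ana"): ["prefers short summaries"],
    ("other", "dm-ana"): ["works in UTC"],
}
linked_accounts = {("acme", "ana"), ("other", "ana")}


def disconnect_account(workspace: str, user: str) -> None:
    # Unlinks the person's account and leaves the DM notes alone.
    linked_accounts.discard((workspace, user))


def disconnect_workspace(workspace: str) -> None:
    # Owner action: deletes every DM note stored with this workspace.
    for key in [k for k in dm_notes if k[0] == workspace]:
        del dm_notes[key]


disconnect_account("acme", "ana")
kept_after_unlink = ("acme", "dm-ana") in dm_notes  # True

disconnect_workspace("acme")
kept_after_disconnect = ("acme", "dm-ana") in dm_notes  # False
```

The notes stored with the other workspace are untouched in both cases.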

If a channel switches between public and private, its channel notes stay with the channel, and Claude keeps reading and adding to them there. Workspace notes Claude saved from the channel while it was public stay in the workspace notes. If those shouldn't stay shared, ask an Owner to delete them from the workspace's memory files in [Claude Tag admin settings](https://claude.ai/admin-settings/claude-tag).

When a public channel becomes private or a guest joins a channel, the new limits on memory don't take effect immediately. They apply once Claude receives the change from Slack and finishes processing it. Until then, Claude may keep following the earlier rules.
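
The public-to-private switch, including the delay, can be sketched by tracking the setting in Slack separately from the setting Claude has processed. This is a simplified model under that assumption; the `Channel` fields, the helper, and the sample notes are hypothetical.

```python
from dataclasses import dataclass, field


# Hypothetical model of one channel's visibility and notes.
@dataclass
class Channel:
    slack_public: bool = True    # the current setting in Slack
    applied_public: bool = True  # the setting Claude has finished processing
    notes: list[str] = field(default_factory=list)


def can_save_to_workspace(channel: Channel) -> bool:
    # The rule follows the processed setting, not the setting in Slack.
    return channel.applied_public


channel = Channel(notes=["reports go out as tables"])
workspace_notes = ["dates use ISO 8601"]  # saved while the channel was public

channel.slack_public = False  # someone makes the channel private
during_delay = can_save_to_workspace(channel)  # True: earlier rules still apply

channel.applied_public = channel.slack_public  # Claude processes the change
after_processing = can_save_to_workspace(channel)  # False
```

Neither step moves or deletes anything: the channel keeps its notes, and the earlier workspace note stays shared until an Owner deletes it.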

> [!WARNING]
>
> In a [self-hosted environment](https://code.claude.com/docs/en/self-hosted-environments), sessions run on your organization's own runners. Shared containers leave behind session transcripts and Claude Tag memory, including memory from private channels and group DMs. A later session on the same container or disk can read and change them. To prevent this risk, Anthropic strongly recommends one fresh container or VM per session, as described in [Harden your deployment](https://code.claude.com/docs/en/self-hosted-environments-deploy#harden-your-deployment).
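
The risk in the warning comes from storage that outlives a session. This rough sketch uses temporary directories as a stand-in for a container's disk; `run_session` and the file names are hypothetical, and a fresh directory illustrates the idea without providing the isolation of a fresh container or VM.

```python
import tempfile
from pathlib import Path


def run_session(disk: Path, note: str) -> list[str]:
    """Hypothetical session: read what is already on disk, then leave a note."""
    leftovers = sorted(p.read_text() for p in disk.glob("*.txt"))
    (disk / f"note-{len(leftovers)}.txt").write_text(note)
    return leftovers


# Shared disk: the second session can read what the first one left behind.
with tempfile.TemporaryDirectory() as shared:
    run_session(Path(shared), "private channel note")
    seen_on_shared = run_session(Path(shared), "public channel note")

# Fresh disk per session: each directory is deleted when its block exits.
with tempfile.TemporaryDirectory() as first:
    run_session(Path(first), "private channel note")
with tempfile.TemporaryDirectory() as second:
    seen_on_fresh = run_session(Path(second), "public channel note")

print(seen_on_shared)  # ['private channel note']
print(seen_on_fresh)   # []
```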

## Manage what Claude Tag remembers

Anyone in the channel can save, read, and correct memory by talking to Claude directly in the channel.

### Make an instruction stick

Claude decides what to save, so it may not keep something you said in passing. To make something permanent, say so explicitly:

```text wrap theme={null}
@Claude remember for this channel: changes go to acme/data-pipeline, never acme/website, and run the lint check before opening any pull request.
```

Keep saved instructions short. Long entries crowd out everything else; memory works best holding stable facts, not a running log of events.

Put longer playbooks in a repository Claude can read. The documents you use to onboard a new teammate work just as well as context for Claude. Link the runbook, style guide, or review checklist in the channel, or store it where Claude can read it, instead of re-describing its contents in memory.

### Check and correct what Claude Tag remembers

Ask Claude in the channel to list everything it has saved to memory:

```text wrap theme={null}
@Claude what do you remember about this channel?
```

If an entry is wrong or stale, tell Claude to update or forget it. Anyone in the channel can read and change channel memory.

Two habits keep memory useful over time:

* **After correcting an entry, have Claude record the fix.** "Update your memory for this channel so this doesn't happen again" turns a one-time fix into a standing one.
* **Prune what your work has outgrown.** Entries written weeks ago can describe a repository, owner, or convention that no longer exists. Ask Claude in the channel to review its memory and drop the entries that no longer apply. For ongoing upkeep, set up a [routine](/docs/claude-tag/users/proactivity) that repeats the review on a schedule; weekly works well.
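
The pruning habit amounts to checking each entry against what still exists. You do this by asking Claude, not by running code, but a minimal sketch makes the test concrete. The entry format, the `prune` helper, and `acme/old-etl` are hypothetical.

```python
# Hypothetical entries, each tagged with the thing it describes.
entries = [
    {"about": "acme/data-pipeline", "text": "run the lint check first"},
    {"about": "acme/old-etl", "text": "deploy on Fridays"},
]
still_exists = {"acme/data-pipeline", "acme/website"}


def prune(entries: list[dict[str, str]], current: set[str]) -> list[dict[str, str]]:
    # Keep an entry only if its subject still exists; age is not checked.
    return [e for e in entries if e["about"] in current]


kept = prune(entries, still_exists)
print([e["text"] for e in kept])  # ['run the lint check first']
```

The sketch tests relevance rather than age, since an old entry about a stable convention is still worth keeping.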

An Owner in your Claude organization can view, edit, or delete the [memory files](/docs/claude-tag/admins/audit) of a workspace and its channels.

## Related resources

* [How Claude Tag works](/docs/claude-tag/concepts/how-it-works): the scope, channel, and thread model behind memory
* [Good habits](/docs/claude-tag/users/good-habits): habits that keep memory accurate