# Choose the model Claude Tag uses
Source: https://claude.com/docs/claude-tag/users/models

Ask Claude to switch models in a Slack thread, set a channel's default model, pick the model for your direct messages, or run a thread in fast mode. See which models you can use and how to confirm which one replied.

Every Claude Tag reply in Slack comes from one Claude model, and you choose which one by asking Claude for it in plain language, the same way you hand it any other task. The footer of each reply names the model that handled it, so you can confirm a switch took effect.

Model choice is part of Claude Tag, which is available on Team and Enterprise plans. It isn't available on individual plans (Free, Pro, Max, or Ultra) or for third-party deployments.

Which models you can ask for depends on your organization; see [which models you can use](#which-models-you-can-use).

## Switch the model in a thread

Tell Claude which model you want, in your own words, in the thread.

```text
@Claude switch to Claude Opus 5.5 for the rest of this thread.
```

To confirm the switch, check the reply footers. The reply that acknowledges the switch still names the previous model, because Claude writes it before the switch takes effect; the new model appears in the footer of the reply after it. If the session can't switch to the model you named, Claude says so in that same reply.

Asking in a thread changes the model for that thread only. To change what new threads in the channel start on, set a [default model for the channel](#set-a-default-model-for-the-channel) instead.
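
The one-reply lag in the footer can look like a failed switch. This minimal Python sketch models only the ordering described here; the `Thread` class, its `reply` method, and the bare model names are hypothetical and aren't part of Claude Tag.

```python
from dataclasses import dataclass
from typing import Optional


@dataclass
class Thread:
    """Hypothetical stand-in for one thread; not a Claude Tag API."""

    model: str

    def reply(self, switch_to: Optional[str] = None) -> str:
        """Return the model name shown in this reply's footer."""
        footer = self.model  # the current model writes the reply
        if switch_to is not None:
            self.model = switch_to  # the switch lands after the reply is written
        return footer


thread = Thread(model="Sonnet")
footers = [
    thread.reply(),                  # an ordinary reply
    thread.reply(switch_to="Opus"),  # the reply that acknowledges the switch
    thread.reply(),                  # the first reply after the switch
]
print(footers)  # ['Sonnet', 'Sonnet', 'Opus']
```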

You can also ask for a switch in a one-to-one direct message, where it applies to that conversation only. In a group DM, the switch applies to the thread you ask in.

You can name a model family instead of a version, for example "use the latest Opus here". Claude switches to the newest model of that family your organization offers.
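
A family request amounts to picking the highest version your organization offers in that family. The sketch below assumes a made-up `OFFERED` list with placeholder version numbers; the `newest_in_family` helper is hypothetical.

```python
from typing import List, Optional, Tuple

Model = Tuple[str, Tuple[int, int]]  # (family, (major, minor))

# Assumption: placeholder versions, not real model releases.
OFFERED: List[Model] = [("opus", (1, 5)), ("opus", (1, 10)), ("sonnet", (2, 0))]


def newest_in_family(family: str, offered: List[Model]) -> Optional[Model]:
    """Return the newest offered model in a family, or None if there isn't one."""
    candidates = [model for model in offered if model[0] == family]
    # Version tuples compare numerically, so (1, 10) ranks above (1, 5).
    return max(candidates, key=lambda model: model[1], default=None)


print(newest_in_family("opus", OFFERED))  # ('opus', (1, 10))
```

"Newest" is measured against your organization's list, so a family request can resolve to different versions in different organizations.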

## Set a default model for the channel

To change what new threads in a channel start on, ask Claude to set the model for the channel, not just the thread.

```text
@Claude use Sonnet for this thread, and make it the default model for this channel.
```

Claude sets the channel's default model, and new threads in the channel start on it. A thread already underway switches to the channel's default at the next message anyone posts there, unless someone in that thread has already had Claude switch models.

If you asked for a family rather than a version, the default keeps following that family: when your organization gets a newer model in it, new threads start on the newer model without anyone changing the setting.

If an Owner or a [Claude Tag admin](/docs/claude-tag/admins/restrict-access#delegate-claude-tag-administration) has set **Channel member edits** to **Block** for the channel, Claude declines to set the channel default; ask for the thread alone instead.
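
The precedence between a channel default and a thread-level switch can be sketched as follows. The `Channel` and `Thread` classes and their fields are hypothetical names for the rules on this page, not Claude Tag internals.

```python
from dataclasses import dataclass


@dataclass
class Channel:
    """Hypothetical channel state."""

    default: str
    member_edits_blocked: bool = False  # Channel member edits set to Block

    def set_default(self, model: str) -> bool:
        """Apply a member's request; return False when Claude would decline."""
        if self.member_edits_blocked:
            return False
        self.default = model
        return True


@dataclass
class Thread:
    """Hypothetical thread state."""

    channel: Channel
    model: str
    switched: bool = False  # True once someone has had Claude switch models here

    def switch(self, model: str) -> None:
        self.model, self.switched = model, True

    def on_message(self) -> str:
        """Adopt the channel default unless this thread was switched directly."""
        if not self.switched:
            self.model = self.channel.default
        return self.model


channel = Channel(default="Opus")
following = Thread(channel, channel.default)
pinned = Thread(channel, channel.default)
pinned.switch("Opus")          # an explicit switch in this thread
channel.set_default("Sonnet")  # the channel default changes afterward
print(following.on_message(), pinned.on_message())  # Sonnet Opus
```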

Admins can set this default in Claude Tag admin settings: an Owner for the whole organization, one workspace, or one channel, and a Claude Tag admin for a workspace or channel. See [choose the model for a scope](/docs/claude-tag/admins/customize#choose-the-model-for-a-scope).

## Choose the model for your direct messages

Open the Claude app's **Home** tab in Slack. When model selection is enabled for your organization, the tab includes a model selector for one-to-one direct messages. New direct message conversations you start with Claude use the model you pick there.

The selector offers only the models your organization allows. It lists each model family as an option, such as **Opus (latest)**, ahead of the specific versions. If you pick a family option, each new direct message conversation starts on the newest model of that family.

The selector doesn't change a conversation already underway. To change one of those, ask Claude to switch in that conversation.
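
One way to picture this is that the selection is resolved once, when a conversation starts. In this sketch the version numbers are placeholders, both helper functions are hypothetical, and listing all family options before any version is an assumed layout.

```python
from typing import List, Tuple

LATEST = " (latest)"


def selector_options(allowed: List[Tuple[str, int]]) -> List[str]:
    """Assumed layout: every family option first, then the specific versions."""
    families = list(dict.fromkeys(family for family, _ in allowed))
    return [f + LATEST for f in families] + [f"{f} {v}" for f, v in allowed]


def start_conversation(choice: str, allowed: List[Tuple[str, int]]) -> str:
    """Resolve the selection to one model at the moment a conversation starts."""
    if choice.endswith(LATEST):
        family = choice[: -len(LATEST)]
        return f"{family} {max(v for f, v in allowed if f == family)}"
    return choice


# Assumption: placeholder versions, not real model releases.
allowed = [("Opus", 1), ("Opus", 2), ("Sonnet", 1)]
options = selector_options(allowed)

first = start_conversation("Opus (latest)", allowed)
allowed.append(("Opus", 3))  # the organization gets a newer Opus model
second = start_conversation("Opus (latest)", allowed)
print(first, "|", second)  # Opus 2 | Opus 3
```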

## Run a thread in fast mode

Fast mode gives a thread faster output at a higher cost per token. It's the same [fast mode as in Claude Code](https://code.claude.com/docs/en/fast-mode), and that page lists the models that support it and what it costs. Use it where response time matters more than cost, such as a thread working a live alert.

Fast mode is available once an Owner [allows it for your organization](/docs/claude-tag/admins/customize#allow-fast-mode). To turn it on, send the [`!fast` command](/docs/claude-tag/users/commands#turn-fast-mode-on-or-off) in the thread.

```text
@Claude !fast
```

Claude confirms with a reply in the thread.

Fast mode runs on Opus models, so a thread on an Opus model stays on it. If the thread is on another model, such as Sonnet, Claude also switches it to the newest Opus model [you can use](#which-models-you-can-use), and the reply names that model. Replies speed up only if that Opus version supports fast mode.

Fast mode applies to the thread you turn it on in, and new threads start at standard speed. The thread goes back to standard speed in any of these cases:

* You send `@Claude !fast off`
* You ask Claude to [switch models](#switch-the-model-in-a-thread)
* The thread's session is replaced, for example when you [restart it](/docs/claude-tag/users/commands#restart-a-stuck-or-wrong-context-session)

After `!fast off`, a thread that Claude switched to Opus stays on Opus. To return to the earlier model, ask Claude to switch.
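
These rules form a small state machine over two values: the thread's model and its speed. The sketch below is one reading of them; the class, its methods, the model names, and the `FAST_CAPABLE` set are all hypothetical, and it leaves out session replacement.

```python
from dataclasses import dataclass

# Assumption: placeholder names, not real model releases or a real support list.
NEWEST_OPUS = "Opus 2"
FAST_CAPABLE = {"Opus 2"}


@dataclass
class Thread:
    """Hypothetical thread state; new threads start at standard speed."""

    model: str
    fast: bool = False

    def fast_on(self) -> None:
        if not self.model.startswith("Opus"):
            self.model = NEWEST_OPUS  # non-Opus threads move to the newest Opus
        self.fast = True

    def fast_off(self) -> None:
        self.fast = False  # the model stays where it is

    def switch_model(self, model: str) -> None:
        self.model, self.fast = model, False

    def replies_are_faster(self) -> bool:
        return self.fast and self.model in FAST_CAPABLE


thread = Thread(model="Sonnet 1")
thread.fast_on()
thread.fast_off()
print(thread.model, thread.fast)  # Opus 2 False
```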

## Which models you can use

Anthropic manages the list of models on offer, and your organization's settings narrow it. The options include Opus and Sonnet models, drawn from the models your organization allows, and in channels that list applies regardless of your own account's model access. Every list you see in Slack, the direct message selector and the models Claude offers to switch to, is already filtered to that set.

To see the current list, ask in the thread.

```text
@Claude what models can I use here?
```

If you ask for a model that isn't on the list, Claude tells you it isn't available, and the thread stays on the model it was already using.
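
As a rough sketch, the usable list is the models on offer that your organization also allows, and a request outside that list changes nothing. The model names and both functions below are hypothetical placeholders.

```python
from typing import List, Set, Tuple

# Assumption: placeholder names, not real model releases.
ON_OFFER = ["Opus 1", "Opus 2", "Sonnet 1"]
ORG_ALLOWS = {"Opus 1", "Sonnet 1"}


def usable_models(on_offer: List[str], org_allows: Set[str]) -> List[str]:
    """Keep only the offered models the organization allows."""
    return [model for model in on_offer if model in org_allows]


def request_switch(current: str, requested: str, usable: List[str]) -> Tuple[str, bool]:
    """Return the thread's resulting model and whether the switch happened."""
    if requested in usable:
        return requested, True
    return current, False  # unavailable: the thread keeps its current model


usable = usable_models(ON_OFFER, ORG_ALLOWS)
print(request_switch("Sonnet 1", "Opus 2", usable))  # ('Sonnet 1', False)
```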

For how your organization's model settings apply in Slack, see [Models your organization allows](/docs/claude-tag/admins/customize#models-your-organization-allows).

## Related resources

* [Get started](/docs/claude-tag/users/getting-started): what else the reply footer links to
* [Commands](/docs/claude-tag/users/commands#turn-fast-mode-on-or-off): where `!fast` works and what Claude replies when it can't change the speed
* [Customize Claude Tag](/docs/claude-tag/admins/customize#choose-the-model-for-a-scope): how admins set a default model per workspace or channel, and how the organization's model policy applies