# Set up routines
Source: https://claude.com/docs/claude-tag/users/proactivity

Claude Tag runs routines you set up from a channel. This page covers scheduled jobs, channel watching, pull request subscriptions, where results post, and how to pause a routine.

You can give Claude standing work, called a routine, from any channel it's in. A routine is a job that runs on a schedule or on pull request activity, such as watching a channel, posting status updates, or following a pull request. You set up a routine in the channel where it should run, and it uses that channel's connections with the same permissions as a typed request.

## Set up standing work

### Scheduled jobs

Describe the schedule you want and the work Claude should do in one message:

```text wrap theme={null}
@Claude every weekday at 9am, read the open threads in this channel, check the tickets and pull requests linked in them, and post a one-line status per item. Skip anything with a ✅ reaction.
```

Name the output format in the job so recurring posts stay scannable.

You can schedule a job to run at most once an hour, and Claude declines a schedule that runs more often.

### Watch channels

Ask Claude to watch named channels and post here when something matches a topic:

```text wrap theme={null}
@Claude watch #product-announce, #eng-announce, and #design-announce. Once a day, post here if anything is relevant to user education. Skip days with nothing.
```

Naming both the channels and the topic is what keeps a watch useful. The watch can cover this channel too ("keep an eye on this channel and post a morning summary").

### Follow a pull request

Claude can subscribe to a single pull request and react when it updates. A subscription is the one way Claude reacts to GitHub events; it wakes on activity on that pull request, such as a comment, a failed check, or a merge. You can't set up a routine from Slack that fires on other repository events, such as every new pull request.

```text wrap theme={null}
@Claude subscribe to PR #482 in acme/data-pipeline. When CI finishes or a review lands, post here, and tag me if anything failed.
```
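
One way to picture the scope of a subscription is as a filter on a single repository and pull request number. This is a minimal sketch of that rule, not how Claude implements it; the `Event` type, the `wakes` helper, the event names, and PR 483 are hypothetical.

```python
from dataclasses import dataclass


@dataclass(frozen=True)
class Event:
    """Hypothetical GitHub event, reduced to the fields this sketch needs."""

    repo: str
    pr: int
    kind: str  # hypothetical labels such as "comment" or "check_failed"


def wakes(subscription: tuple[str, int], event: Event) -> bool:
    """Hypothetical helper: True only for activity on the subscribed pull request."""
    return (event.repo, event.pr) == subscription


subscription = ("acme/data-pipeline", 482)
print(wakes(subscription, Event("acme/data-pipeline", 482, "check_failed")))  # True
# A different pull request opening in the same repository doesn't match.
print(wakes(subscription, Event("acme/data-pipeline", 483, "opened")))  # False
```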

## Routine recipes

Each recipe below sets up a complete routine with one message. Adapt the channel names, repositories, and times to your own, and name the timezone in each message, since schedules run in UTC.

### Daily standup summary

Claude posts a morning rollup of open threads and anything waiting on someone, before the team starts the day.

```text wrap theme={null}
@Claude every weekday at 9am Pacific, post a summary of open threads in this channel and anything that looks like it's waiting on someone.
```

Asking for anything "waiting on someone" makes the rollup surface pending actions, not just recap the threads; [Catch up](/docs/claude-tag/users/use-cases/catch-up) has the one-off version.

### Weekly channel digest

Claude posts one recap at the end of each week, so the channel has a single place to see what happened.

```text wrap theme={null}
@Claude every Friday at 3pm Eastern, post a digest of this week in this channel: what got decided, what's still open, and anything waiting on someone.
```

For an intake channel, the [Triage requests](/docs/claude-tag/users/use-cases/triage-requests) version of this rollup also sweeps posts that never tagged Claude.

### Watch a pull request until it merges

Claude subscribes to a single pull request and posts as it moves through CI, review, and merge.

```text wrap theme={null}
@Claude subscribe to PR #482 in acme/data-pipeline. Post here when CI finishes, a review lands, or it merges, and tag me if anything failed.
```

[Follow a pull request](#follow-a-pull-request) explains what the subscription reacts to.

### Alert investigation when a monitor fires

Claude checks the alerting dashboard on a schedule and posts a first pass at diagnosis for anything new, so the investigation is underway before anyone asks. This recipe needs a monitoring connection such as Datadog or PagerDuty; [Watch monitors and alerts](/docs/claude-tag/users/use-cases/watch-monitors) has the full setup.

```text wrap theme={null}
@Claude every two hours, check the alerting dashboard against its last state. For anything new, post when it started, what changed around then, and what to look at first.
```

The routine posts only when something changed, not on every check.
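
Checking the dashboard "against its last state" amounts to a set difference between two snapshots. Here is a minimal sketch of that idea, assuming each alert has a stable ID; the `check` helper and the alert IDs are hypothetical, and this isn't how Claude stores state.

```python
from typing import Optional


def check(previous: set[str], current: set[str]) -> Optional[str]:
    """Hypothetical helper: return a post for new alerts, or None to stay quiet."""
    # Assumption: alert IDs are stable between checks, so "new" means
    # present now and absent last time.
    new = sorted(current - previous)
    if not new:
        return None
    return "New alerts: " + ", ".join(new)


# Hypothetical alert IDs from three consecutive checks.
first = {"api-latency"}
second = {"api-latency"}
third = {"api-latency", "queue-depth"}

print(check(first, second))  # None
print(check(second, third))  # New alerts: queue-depth
```

In this sketch an alert that clears produces no post, because the example prompt asks only about new ones. If you want recoveries reported too, say so in the message.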

### Automatic triage for new requests

Claude answers, deduplicates, and routes requests as they arrive. This recipe is a standing role rather than a schedule; "remember for this channel" saves it to [channel memory](/docs/claude-tag/users/memory), so it applies to everyone's threads.

```text wrap theme={null}
@Claude remember for this channel: when someone tags you on a request, check whether it duplicates something already reported, answer it directly if the answer exists, and otherwise route it to the right owner with a one-line summary.
```

Pair it with a weekly rollup so untagged posts are still swept; [Triage requests](/docs/claude-tag/users/use-cases/triage-requests) has both messages.
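
The triage message describes three steps in order: check for a duplicate, answer if possible, and otherwise route. A minimal sketch of that order follows. It swaps in exact topic lookups where Claude would use judgment, and the `triage` helper, topics, answers, and owners are all hypothetical.

```python
def triage(
    topic: str,
    reported: set[str],
    answers: dict[str, str],
    owners: dict[str, str],
) -> str:
    """Hypothetical helper: pick one action per request, in the prompt's order."""
    # Assumption: an exact topic match stands in for Claude's duplicate check,
    # and a duplicate ends the triage.
    if topic in reported:
        return f"duplicate: {topic}"
    if topic in answers:
        return f"answer: {answers[topic]}"
    # Assumption: requests with no known owner are flagged as unassigned.
    return f"route: {owners.get(topic, 'unassigned')}"


# Hypothetical channel state.
reported = {"vpn-down"}
answers = {"reset-password": "use the self-service page"}
owners = {"new-laptop": "it-team"}

print(triage("vpn-down", reported, answers, owners))  # duplicate: vpn-down
print(triage("new-laptop", reported, answers, owners))  # route: it-team
```

Putting the duplicate check first keeps owners from getting the same request twice.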

## Where a routine posts its results

A routine you set up from inside a thread usually reports back in that thread each time it runs. To keep the results in the thread, ask Claude to report back there when you set the routine up.

If a routine's results start posting at the channel's top level instead, disable the routine and set it up again from the thread where you want them.

For a routine you set up at the channel's top level, Claude usually announces each run in a short top-level message and does the work in the thread under it. To follow up on any routine post, mention `@Claude` in a reply under it.

## Manage standing work

Anyone in the channel can manage its standing work:

* **List.** Ask "what routines do you have set up in this channel?", or send [`@Claude !scheduled`](/docs/claude-tag/users/commands#list-the-routines-in-a-channel).
  * When you ask in plain language from inside a thread, Claude lists that thread's own routines first and may leave out the rest of the channel's. To get them all, ask for "every routine in this channel" or use `!scheduled`, which lists the channel's routines wherever you send it.
  * To list another channel's routines, add a channel mention or the channel's ID, as in `@Claude !scheduled #other-channel`. Pick the channel from Slack's autocomplete so it lands as a real mention, since a typed name on its own isn't accepted.
* **Reschedule, pause, or stop a routine.** Name the routine and the change, as in "disable the Friday rollup" or "move the standup summary to 10am Pacific".
* **Change what a routine does.** Ask Claude to stop the routine, then set up a replacement from the channel where the results should post.

Standing work is visible to the channel: jobs post into the channel they belong to, or into another public channel you name that Claude has been added to.

A channel's routines keep running if their creator leaves the channel, is removed from your Claude organization, or has their Slack account deactivated, and anyone still in the channel can disable them. Routines a person set up in a one-to-one direct message with Claude belong to that person's account and are turned off when the person is removed from your Claude organization.
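
What happens to a routine when its creator's access changes can be laid out as a small lookup. This is a minimal sketch of the cases this page states; the labels and the `keeps_running` helper are hypothetical, and any case the page doesn't cover returns `None` instead of a guess.

```python
from typing import Optional

# Hypothetical labels: (where the routine lives, what happened to its creator).
OUTCOMES = {
    ("channel", "left_channel"): True,
    ("channel", "removed_from_org"): True,
    ("channel", "slack_deactivated"): True,
    ("direct_message", "removed_from_org"): False,
}


def keeps_running(location: str, change: str) -> Optional[bool]:
    """Hypothetical helper: True or False if stated, None if not covered."""
    return OUTCOMES.get((location, change))


print(keeps_running("channel", "removed_from_org"))  # True
print(keeps_running("direct_message", "removed_from_org"))  # False
```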

A few boundaries apply:

* A job runs with the channel's connections, the same as an interactive request.
* Claude can post a job's output into another public channel in the same workspace only if the job's own channel is public and Claude has been added to the target channel. It labels the message with the channel it came from.
* A routine you set up in a [group DM](/docs/claude-tag/users/group-dms) posts its output in that group DM only.
* Claude doesn't post a channel job's output into a different channel that's private or externally shared, or into a DM or group DM, and doesn't message people directly. It does send a completion or failure notice to whoever set up the routine, if that person's Slack account is connected to their Claude account.
* Schedules run in UTC. Name the timezone when you set a schedule, as in "every weekday at 9am Pacific". With no timezone in your message, Claude uses the one on your Slack profile. To confirm the time Claude set, send [`@Claude !scheduled`](/docs/claude-tag/users/commands#list-the-routines-in-a-channel), which lists schedules in UTC.
* A routine runs at a fixed UTC time, so each daylight saving change shifts its local time by an hour, in the same direction the clocks move. A routine running at 9am Pacific moves to 10am after the clocks go forward, or to 8am after they go back. Ask Claude to reschedule the routine to the local time you want.
* A scheduled job that touches a github.com repository uses the same GitHub connection your admin set up for interactive work. See [Configure GitHub access](/docs/claude-tag/admins/configure-github#scheduled-work-uses-the-same-connection).
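
The posting boundaries above combine into a single yes-or-no check. Here is a minimal sketch of how they fit together, not Claude's implementation; the `Conversation` type, its fields, the `can_post` helper, and the conversation names are hypothetical.

```python
from dataclasses import dataclass


@dataclass(frozen=True)
class Conversation:
    """Hypothetical model of a Slack conversation."""

    name: str
    kind: str  # "public", "private", "dm", or "group_dm"
    workspace: str = "acme"
    externally_shared: bool = False
    claude_added: bool = True


def can_post(source: Conversation, target: Conversation) -> bool:
    """Hypothetical helper: may a job set up in source post its output to target?"""
    # A job can post where it was set up, including a group DM.
    if source == target:
        return True
    # Posting elsewhere needs every condition to hold.
    # The target can't be private or externally shared.
    return (
        source.kind == "public"
        and target.kind == "public"
        and not target.externally_shared
        and target.workspace == source.workspace
        and target.claude_added
    )


# Hypothetical conversations.
team = Conversation("team", "public")
announce = Conversation("announce", "public")
leads = Conversation("leads", "private")

print(can_post(team, announce))  # True
print(can_post(leads, announce))  # False: the job's own channel is private
print(can_post(team, leads))  # False: the target is private
```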
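
The daylight saving shift follows from the offsets: Pacific time is UTC-8 in standard time and UTC-7 in daylight time. This minimal sketch works through the 9am Pacific case with those fixed offsets; the `convert_hour` helper is hypothetical and only illustrates the arithmetic.

```python
from datetime import datetime, timedelta, timezone

PST = timezone(timedelta(hours=-8))  # Pacific standard time
PDT = timezone(timedelta(hours=-7))  # Pacific daylight time


def convert_hour(hour: int, source: timezone, target: timezone) -> int:
    """Hypothetical helper: convert an hour between two fixed UTC offsets."""
    # The date is arbitrary because both offsets are fixed.
    moment = datetime(2025, 1, 1, hour, tzinfo=source)
    return moment.astimezone(target).hour


# Set during standard time, then the clocks go forward.
utc_hour = convert_hour(9, PST, timezone.utc)
print(utc_hour, convert_hour(utc_hour, timezone.utc, PDT))  # 17 10

# Set during daylight time, then the clocks go back.
utc_hour = convert_hour(9, PDT, timezone.utc)
print(utc_hour, convert_hour(utc_hour, timezone.utc, PST))  # 16 8
```

The UTC hour never moves; only its local reading does. Since `!scheduled` lists schedules in UTC, a 9am Pacific routine should show 17:00 in standard time and 16:00 in daylight time if it's set correctly for the season.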

## Related resources

* [Use case library](/docs/claude-tag/users/use-cases): every entry has a proactive form to copy
* [Prompt library](/docs/claude-tag/users/prompt-library#manage-routines): prompts to create, audit, and stop routines
* [Good habits](/docs/claude-tag/users/good-habits): write schedules that keep working