# Prompt library
Source: https://claude.com/docs/claude-tag/users/prompt-library

Copy-paste prompts for Claude Tag in Slack, each with an explanation of why it works. Covers first messages, handoffs, channel rules, memory checks, routines, fan-out, and steering.

These prompts are ready to copy, paste, and adapt: swap in your own channel names, services, and repositories. Each comes with the reason it works, so you can keep the mechanism when you change the words.

## First messages in a new channel

Ask what Claude can access from this channel:

```text wrap theme={null}
@Claude what can you access from this channel?
```

**Why it works**: what Claude can do differs per channel. Without checking its access first, Claude may suggest tasks it can't do here.

Get a personalized starting point:

```text wrap theme={null}
@Claude learn what you can about my role from this workspace, then tell me three tasks you could take off my plate this week.
```

**Why it works**: it's a discovery task with a bounded output. By asking for three tasks, you get a list you can judge in ten seconds and reuse as a menu of what to hand off next.

Start with a low-stakes task:

```text wrap theme={null}
@Claude catch me up on this channel since Monday.
```

**Why it works**: you bound the task with "since Monday", and you can grade the result yourself because you were there.

## Forward a message as a task

To turn an existing Slack message, such as a bug report or a request someone posted, into a task, forward it to a channel Claude is in. In the message you attach when forwarding, name the deliverable and say what Claude should do if that deliverable isn't possible. Claude reads the forwarded message, so you don't need to retype its contents.

```text wrap theme={null}
@Claude investigate this. If it's something we can fix, open a draft PR; if not, post who owns it and why it's theirs.
```

**Why it works**: by giving Claude both branches, you get a useful result whether or not a fix is possible.
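
To reuse the two-branch shape for other forwarded messages, here is a minimal template. Everything in angle brackets is a placeholder for your own words, and the phrasing is one option rather than a required syntax:

```text wrap theme={null}
@Claude <placeholder: what to do with the forwarded message>. If <placeholder: condition>, <placeholder: deliverable>; if not, <placeholder: what to post instead>.
```

Fill the fallback branch with something you can act on, such as an owner or a reason, so the thread doesn't end at "not possible".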

To hand over a discussion too long to forward, paste the thread's link instead:

```text wrap theme={null}
@Claude read the thread linked below and take over the fix it describes. Post your plan here before changing anything.
```

**Why it works**: Claude works in the thread where you pasted the link, not in the thread you linked, so it uses this channel's connections and this channel can see the result. By asking Claude to post its plan first, you can redirect it before it starts. To read a linked thread in a public channel, Claude must be a member of that channel. It can read a private channel's threads [only from inside that channel](/docs/claude-tag/users/good-habits#pick-the-right-surface). If Claude says it can't read the link, run `/invite @Claude` in the linked public channel, or forward the messages instead.
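
A minimal sketch of the invite route, assuming the linked thread is in a public channel. Send this in the linked channel:

```text wrap theme={null}
/invite @Claude
```

Then reply in the thread where you pasted the link. This wording is only a suggestion:

```text wrap theme={null}
@Claude I've added you to the linked channel. Try the link again, and post your plan here before changing anything.
```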

## Shape how the channel works

Use the prompts below to set channel-wide behavior that applies to every thread, not just yours.

```text wrap theme={null}
@Claude remember for this channel: keep replies short, and always include a link to the source.
```

**Why it works**: you're explicitly telling Claude to save the rule. Claude usually doesn't keep preferences you mention in passing.

```text wrap theme={null}
@Claude stay quiet in this channel unless tagged.
```

**Why it works**: you're stating a standing rule for the channel, so Claude applies it beyond the current conversation.

```text wrap theme={null}
@Claude remember for this channel: treat every top-level post as a task and pick it up without waiting for a mention.
```

**Why it works**: Claude already [picks up untagged posts when it judges a reply is warranted](/docs/claude-tag/users/when-claude-responds), and it weighs this channel-memory rule in that judgment, so teammates don't have to remember to tag Claude on posts with a concrete ask. If a post doesn't state a need, or if a teammate has already claimed the task, Claude may not respond to it. In [a channel Claude has stopped reading](/docs/claude-tag/users/when-claude-responds#when-claude-stops-reading-a-channel), mention `@Claude` so that it replies and starts reading the channel again.
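
If an untagged post went unanswered, one way to cover both causes in a single message is to mention Claude and state the ask. In this sketch, the text in angle brackets is a placeholder for your own request:

```text wrap theme={null}
@Claude pick up the request in this thread: <placeholder: one line saying what you need>.
```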

## Check and correct memory

```text wrap theme={null}
@Claude what do you remember about this channel?
```

**Why it works**: Claude decides what to save, so ask to see what it kept.

```text wrap theme={null}
@Claude that's outdated. Forget the entry about the old project name.
```

**Why it works**: you name the specific entry, so Claude doesn't have to guess what's stale, as it would with "clean up your memory".

```text wrap theme={null}
@Claude update your memory for this channel so this doesn't happen again.
```

**Why it works**: when you correct Claude in a thread, you fix that thread only. With this message, Claude saves the correction and applies it in everyone's future threads.
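
If the thread covered several corrections, it may help to spell out the one you want saved, for the same reason naming an entry helps when you delete one. A minimal variant, where the text in angle brackets is a placeholder for your own rule:

```text wrap theme={null}
@Claude update your memory for this channel: <placeholder: the corrected rule, in one sentence>. Then tell me what you saved.
```

Asking Claude to repeat what it saved lets you check the wording.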

## Manage routines

Create, audit, and stop the scheduled jobs Claude runs in this channel. For paste-ready schedules by scenario, like a daily standup summary or a weekly digest, see [Routine recipes](/docs/claude-tag/users/proactivity#routine-recipes).

```text wrap theme={null}
@Claude every Friday at 3pm, post a summary of this week's requests: how many, top themes, and anything still unrouted.
```

**Why it works**: you name the schedule and the post's contents, so Claude posts the same shape every week and you can compare one week with the last. By asking for anything still unrouted, you get a sweep for dropped requests, not just a recap.
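
To adapt the routine, keep its three parts: a schedule, a fixed list of contents, and a sweep for open items. A minimal template, where everything in angle brackets is a placeholder and the phrasing is one option rather than a required syntax:

```text wrap theme={null}
@Claude every <placeholder: day> at <placeholder: time>, post <placeholder: what to summarize>: <placeholder: first field>, <placeholder: second field>, and anything still <placeholder: open state, such as unassigned>.
```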

```text wrap theme={null}
@Claude what routines do you have set up in this channel?
```

**Why it works**: schedules are channel state, and someone else may have set them up. Check what exists before you create a duplicate digest. When you ask in plain language from inside a thread, Claude lists that thread's routines first and may leave out the rest of the channel's, so inside a thread, send `@Claude !scheduled` instead.
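
For example, assuming you're inside a thread and want to check the channel's routines before adding one, send the command as its own message:

```text wrap theme={null}
@Claude !scheduled
```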

```text wrap theme={null}
@Claude disable the daily digest job.
```

**Why it works**: you name which job. Any channel member can disable a scheduled job; you don't need to find an admin to stop a noisy routine.

## Fan out work across threads

Give Claude a list of independent tasks in a channel thread, and ask it to open one thread per task. Claude posts a top-level message for each task in the same channel, works in the replies under it, and replies in the thread where you asked with a link to each new thread.

```text wrap theme={null}
@Claude for each of these issues, start a new thread in this channel and fix it there. Open a draft PR in each, and post the links here when the threads are up.
```

**Why it works**: each new thread [runs its own session](/docs/claude-tag/users/good-habits#start-a-new-thread-for-a-new-task) in its own sandbox, so the tasks run at the same time and you can review each one on its own. To continue one existing discussion in a new thread instead, use [`!fork`](/docs/claude-tag/users/commands#fork-a-thread).
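
A sketch of the full message with the task list included. The three entries in angle brackets are placeholders for your own issue links or descriptions, and the sketch assumes the tasks don't depend on one another:

```text wrap theme={null}
@Claude for each of these issues, start a new thread in this channel and fix it there. Open a draft PR in each, and post the links here when the threads are up.
1. <placeholder: first issue link>
2. <placeholder: second issue link>
3. <placeholder: third issue link>
```

If one task needs another's result, keep them in the same thread, since each new thread runs its own session.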

## Steer work mid-thread

Reply in the same thread; once Claude is working there, you don't need to @-mention it again.

```text wrap theme={null}
Status check: what's done and what's left?
```

**Why it works**: you're replying to the session that's running the task, which has the full context. If you ask in a new thread instead, Claude starts a second session that knows nothing about the first.

```text wrap theme={null}
Change of plan: target the staging config instead, and post the diff here before applying anything.
```

**Why it works**: when you redirect in the thread, Claude keeps everything the session has already learned. By asking for the diff first, you and the channel can review the change before Claude applies it.

```text wrap theme={null}
Post the draft to the thread, or commit and push what you have, then keep going.
```

**Why it works**: the thread is durable but [the isolated workspace behind it isn't](/docs/claude-tag/concepts/how-it-works#what-survives-between-replies). Anything Claude posts to the thread or pushes to a branch survives when the idle workspace is recycled; files that exist only in that workspace don't.

## Task starters, by shape

Each entry in the use case library gets one starter here; the linked page has the full setup and the reasoning behind its prompts.

| To do this | Paste this |
| :- | :- |
| [Triage requests](/docs/claude-tag/users/use-cases/triage-requests) | "remember for this channel: when someone tags you on a request, check whether it duplicates something already reported, answer it directly if the answer exists, and otherwise route it to the right owner with a one-line summary. Track recurring themes." |
| [Catch up](/docs/claude-tag/users/use-cases/catch-up) | "what got decided in this thread, and what's still open?" |
| [Create an artifact](/docs/claude-tag/users/use-cases/create-artifacts) | "turn this thread into a one-page decision doc" |
| [Track a project](/docs/claude-tag/users/use-cases/track-projects) | "where are we on the migration? What's blocked and on whom?" |
| [Answer a data question](/docs/claude-tag/users/use-cases/answer-data-questions) | "show signup growth by week, and explain the dips discussed above" |
| [Find an answer in the docs](/docs/claude-tag/users/use-cases/find-answers) | "what's our policy on data retention, and which doc says so?" |
| [Pull deal state](/docs/claude-tag/users/use-cases/pull-deal-state) | "what's the state of the Acme renewal?" |
| [Watch monitors](/docs/claude-tag/users/use-cases/watch-monitors) | "every morning at 7, check the dashboards and post one line per service" |
| [Fix a bug](/docs/claude-tag/users/use-cases/fix-bugs) | "in acme/data-pipeline, reproduce the bug in this thread, fix it, and open a draft PR" |
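
The starters in the table leave out the mention. As a sketch, assuming Claude isn't already working in the thread, here is the last starter ready to send, with the repository swapped for a placeholder in angle brackets:

```text wrap theme={null}
@Claude in <placeholder: owner/repo>, reproduce the bug in this thread, fix it, and open a draft PR
```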

## Related resources

* [Use case library](/docs/claude-tag/users/use-cases): the full setup behind each starter
* [Good habits](/docs/claude-tag/users/good-habits): the habits these prompts are built from
* [Getting started](/docs/claude-tag/users/getting-started): the basics, if you haven't sent a first message yet