# Troubleshoot Claude Tag in channels and DMs
Source: https://claude.com/docs/claude-tag/users/troubleshooting

Fixes for common Claude Tag problems in Slack: no reply after a reaction, queued or failed sessions, lost work, missing connections, blocked links and websites, and DM or account errors.

When something goes wrong mid-conversation, the cause is usually one of a small set. Each entry below has the same three parts: what you see, what it means, and how to resolve it. For setup and credential errors, see the [admin troubleshooting page](/docs/claude-tag/admins/troubleshooting).

Many fixes end with something to send your admin. On this page, "admin" means whoever manages your organization's Claude account at claude.ai, who is often not the same person as your Slack administrator. If you don't know who that is, ask whoever set Claude up in your workspace.

## No response or silence

### Mentioning @Claude does nothing at all

**What you see**

`@Claude` gets no reaction and no reply.

**What it means**

Total silence has several possible causes, from the app not being installed to the channel being turned off, and the checks below separate them.

**How to resolve**

Work through these in order. Each step says what success looks like and where to go if it fails.

1. **Is the Claude app installed in this workspace?** Start typing `@Claude` in any channel.
   * **Works**: Slack autocompletes to a Claude app with an app badge. If more than one Claude app appears, check with your admin which one to use.
   * **Fails**: nothing autocompletes, or only a person named Claude appears. The app isn't installed; this needs your admin (send them the [setup overview](/docs/claude-tag/admins/setup-overview)).
2. **Is Claude in this channel?** Type `/invite @Claude` in the channel's message box, not in a thread reply. Slack rejects `/invite` inside threads ("/invite is not supported in threads. Sorry!").
   * **Works**: Slack posts "Claude was added to #channel" (or "is already in this channel"). Mention it again.
   * **Fails**: Slack says you can't add apps to this channel (a Slack Connect or guest-restricted channel); try an internal channel instead. If Slack says "You don't have permission to invite people to this channel", the channel or workspace limits who can add people. In Slack, open **Channel details** → **Agents & apps** (called **Integrations** in some Slack versions), select **Add**, and pick **Claude**, or ask someone who can add people to the channel to add Claude.
3. **Is Claude Tag turned on for this channel?** Mention it again now that it's invited.
   * **Works**: it reacts and replies.
   * **Fails**: Claude replies with one of these notices, and each needs your admin:
     * **A notice that starts "Claude isn't on in this channel yet"**: your admin hasn't finished setting up Claude Tag. Send them [Launch Claude Tag](/docs/claude-tag/admins/setup-overview#launch-claude-tag).
     * **A notice that starts "Claude is off in channels shared across your Slack workspaces"**: an admin has turned Claude off for channels that span more than one workspace. Send them [Claude is disabled in this channel](/docs/claude-tag/admins/troubleshooting#claude-is-disabled-in-this-channel).
     * **A notice that says "Claude is disabled in this channel"**: Claude Tag is turned off for the channel, its workspace, or the organization. Send them [Claude is disabled in this channel](/docs/claude-tag/admins/troubleshooting#claude-is-disabled-in-this-channel).
     * **A notice that the legacy Claude in Slack bot is retired**: the channel still uses the **Legacy (disabled)** version. Send them [The legacy Claude in Slack bot is retired](/docs/claude-tag/admins/troubleshooting#the-legacy-claude-in-slack-bot-is-retired-effective-october-5-2026).

If `@Claude` still gets no reaction and no reply after all three, send the [admin entries for a silent workspace](/docs/claude-tag/admins/troubleshooting#nothing-responds) to an admin. For silence in one channel, send them to your Claude admin. For silence across a whole workspace or a whole Enterprise Grid, send them to whoever administers Slack for you, because the fix usually needs a Slack admin.
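
The three checks above form an ordered decision, where the first failure determines the fix. A minimal sketch of that order follows, assuming you record what you saw at each step. `ChannelChecks`, `next_step`, and the action strings are hypothetical names for illustration, and matching notices by substring is an assumption.

```python
from dataclasses import dataclass
from typing import Optional

# Fragments of the notices listed above, mapped to hypothetical action labels.
NOTICE_ACTIONS = {
    "Claude isn't on in this channel yet": "send admin: Launch Claude Tag",
    "Claude is off in channels shared across": "send admin: disabled entry",
    "Claude is disabled in this channel": "send admin: disabled entry",
    "legacy Claude in Slack bot is retired": "send admin: legacy bot entry",
}


@dataclass
class ChannelChecks:
    """Hypothetical record of what you observed at each step."""
    app_autocompletes: bool       # step 1
    claude_in_channel: bool       # step 2
    replied: bool                 # step 3
    notice: Optional[str] = None  # text of any notice from step 3


def next_step(checks: ChannelChecks) -> str:
    """Return the action for the first check that failed."""
    if not checks.app_autocompletes:
        return "send admin: setup overview"
    if not checks.claude_in_channel:
        return "add Claude from Channel details, or try an internal channel"
    if checks.replied:
        return "fixed"
    # Assumption: a substring match is enough to identify the notice.
    for fragment, action in NOTICE_ACTIONS.items():
        if checks.notice and fragment in checks.notice:
            return action
    # No recognized notice after all three checks.
    return "send admin: silent workspace entries"
```

The order matters because a later check says nothing useful while an earlier one is failing: an uninstalled app can't be invited.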

### Claude replies to me but not to a teammate

**What you see**

Claude answers your mentions in a channel, but a teammate's mentions in the same channel get silence or a refusal.

**What it means**

Mentioning Claude in a channel doesn't require the sender to have a Claude account or seat, so by default anyone in the workspace can use it. Your organization can restrict that with the [member access setting](/docs/claude-tag/admins/restrict-access#restrict-who-can-use-claude), in which case members outside the restriction are declined.

**How to resolve**

Have the teammate mention `@Claude` themselves and report the exact text of any reply; the reply is the diagnosis.

* No reaction and no reply at all: unusual when it works for you in the same channel; send your admin the exact channel and person.
* A message about guests: see [the guest entry below](#claude-doesn%E2%80%99t-respond-in-channels-that-include-guests).
* A message about permissions or access: your organization restricts who can use Claude; send your admin [the member access setting](/docs/claude-tag/admins/restrict-access#restrict-who-can-use-claude).

### Claude reacted or started thinking, then never replied

**What you see**

Claude added a reaction to your message, or a working indicator appeared under the thread (in a DM, an "is thinking…" line), but no reply arrived.

**What it means**

A reaction or a working indicator without a reply usually means Claude is still working, not that your message was dropped.

**How to resolve**

1. Send [`@Claude !status`](/docs/claude-tag/users/commands#check-whether-claude-is-still-working) in the same thread. Claude tells you, in a note only you can see, whether it's still working and for how long, without interrupting the work. If the note says Claude got disconnected, @-mention Claude in the thread and it picks up where it left off, with no restart needed.
2. If the silence has stretched well past what the task should need, send [`@Claude !restart`](/docs/claude-tag/users/commands#restart-a-stuck-or-wrong-context-session) in the thread; it archives the session and starts a fresh one that still reads the thread. Starting a new thread and restating the request also works.

> [!WARNING]
>
> Restarting abandons whatever the session was midway through, and there's no way to resume it. A silent session may still be working through a long task, so treat `!restart` as a last resort.

### Claude says my session is queued or failed to start

**What you see**

Claude posts in the thread:

> Still waiting for available capacity — your request is queued and will start automatically. Replies in this thread are picked up automatically.

Or, if the session never started:

> Session failed to start: the session container never connected — please try again

**What it means**

The first message means the session was created and is waiting for capacity to run it. The session normally starts on its own within a few minutes. If your organization runs Claude's sessions on its own infrastructure, the wait lasts until that infrastructure starts the session.

The second message means the session didn't start at all. The failure is usually temporary.

**How to resolve**

* For the capacity message, wait a few minutes. To add context while waiting, @-mention Claude in the same thread rather than starting a new one. A new thread only queues a second session behind the first. If Claude still hasn't started after several more minutes, send your admin [Still waiting for available capacity](/docs/claude-tag/admins/troubleshooting#still-waiting-for-available-capacity).
* For the failed-start message, mention Claude in the same thread to retry. If the session fails to start again, ask an admin.

### Claude didn't react to a message I edited

**What you see**

You edited a sent message to add `@Claude`, and nothing happened.

**What it means**

Editing a sent message to add a mention doesn't trigger a response; Claude only picks up mentions from new messages.

**How to resolve**

Send a new message with the mention included.

### Claude is silent in a channel shared with another company

**What you see**

A mention in a Slack Connect channel, one shared with another company, gets no answer and no notice, gets a reply only you can see, or gets a notice saying the thread's earlier session can't continue.

**What it means**

Find what you saw in this list:

* **No answer and no notice.** By default, Claude is off in Slack Connect channels and posts no notice there. An Owner or a Claude Tag admin can [turn Claude on for Slack Connect channels](/docs/claude-tag/admins/restrict-access#slack-connect-channels). If your admin has turned Claude on and it still doesn't answer, your admin can check the cases listed there.
* **A reply only you can see.** If Claude's reply starts "This is a shared Slack Connect channel, and here I only act on requests from people in the host organization with a connected Claude account", the company that set up Claude in this channel has limited it to its own members.
* **A notice about the thread's earlier session.** The notice "This channel is now shared with another organization through Slack Connect, so this thread's earlier session can't continue here" means Claude was working in this thread before the channel was shared. Mention `@Claude` in a new thread.

A channel shared across workspaces inside your Enterprise Grid is different:

* **Every workspace belongs to your Claude organization, and Claude is on for these channels.** Claude answers, but with only your organization's default access and settings, so a repository or an instruction set up for that channel doesn't apply. A notice in the thread points this out from time to time.
* **An admin has turned Claude off for these channels.** You may see "Claude is off in channels shared across your Slack workspaces" instead of an answer.
* **The workspaces are connected to different Claude organizations.** You see "This channel is shared among several Claude workspaces, so Claude cannot respond here" instead of an answer.

Where guest access is restricted, you may first see "This channel is shared across multiple workspaces, and Claude can't verify whether it includes guests, so Claude can't respond here."

Each of these Enterprise Grid messages means the channel spans more than one workspace. The [admin entries on these messages](/docs/claude-tag/admins/troubleshooting#this-channel-is-shared-across-multiple-workspaces) explain what causes each one and what an admin can change.
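
The Enterprise Grid cases above can be sketched as a small lookup from the channel's situation to the outcome you see. The function name and its parameters are hypothetical names for illustration, not how Claude Tag is built.

```python
def grid_channel_outcome(
    claude_orgs: set,
    turned_off_by_admin: bool,
    guest_check_blocked: bool = False,
) -> str:
    """Hypothetical summary of outcomes in a multi-workspace Grid channel.

    claude_orgs holds the Claude organization each workspace is connected to.
    """
    # Where guest access is restricted, this message may appear first.
    if guest_check_blocked:
        return "refused: can't verify guests"
    # The workspaces are connected to different Claude organizations.
    if len(claude_orgs) > 1:
        return "refused: several Claude workspaces"
    if turned_off_by_admin:
        return "refused: off in shared channels"
    # Claude answers, but channel-specific repositories and instructions don't apply.
    return "answers with organization defaults only"
```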

**How to resolve**

Move the conversation to an internal channel that belongs to a single workspace, or to a DM, and mention Claude there. For a Slack Connect channel, you can also ask your admin to [turn Claude on there](/docs/claude-tag/admins/restrict-access#slack-connect-channels).

If a notice only you can see starts "Claude can't work with you in this conversation: it couldn't confirm", ask your admin instead to check the [causes of that notice](/docs/claude-tag/admins/troubleshooting#claude-can%E2%80%99t-work-with-you-in-this-conversation).

### Couldn't check this channel just now

**What you see**

Claude replies in the channel:

> Couldn't check this channel just now. Please try again in a moment.

**What it means**

When your organization restricts Claude in channels that include guests (the default), Claude checks each channel for guests before replying. That check briefly failed, so Claude declined this reply rather than guess.

**How to resolve**

Mention Claude again; the check usually passes on retry. If the same channel hits this repeatedly, send your admin [the admin entry on this message](/docs/claude-tag/admins/troubleshooting#couldn%E2%80%99t-check-this-channel-just-now).

### Claude doesn't respond in channels that include guests

**What you see**

Claude replies in the channel:

> Claude doesn't respond in channels that include guests. You can remove the guests from this channel (Channel details -> Members -> filter by "guests"), or a claude.ai organization owner can allow it in Claude Tag settings under Advanced -> "Allow Claude to work in channels with guests".

**What it means**

The channel includes at least one Slack guest account, and your organization restricts Claude in channels that include guests (the default).

**How to resolve**

Any of these fixes works:

* Remove the guests from the channel. In Slack, open **Channel details** → **Members** and filter by "guests"; guests show a **guest** badge on their Slack profile.
* Move the conversation to a channel with no guests.
* Ask a claude.ai organization owner to change the guest setting for this channel, and send them [the guest access setting](/docs/claude-tag/admins/restrict-access#restrict-guest-channels). They can let Claude reply with only the channel's own setup, or with full access. If you don't know who your organization's owners are, ask whoever set Claude up in your workspace.

The guest access setting restores replies, not workspace search. Claude can't search the workspace from a channel that includes guests, even when it's allowed to respond there. Removing the guests or moving the conversation to a channel with no guests restores search as well.

If the fix worked, a mention in the channel gets a reply.
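
Replies and workspace search follow separate rules in a channel with guests, which is why one fix restores both and another restores only replies. A minimal sketch of the two rules as described above; `guest_capabilities` and its parameters are hypothetical names.

```python
def guest_capabilities(has_guests: bool, guests_allowed: bool) -> dict:
    """Hypothetical view of what Claude can do, given the guest rules above."""
    return {
        # Replies work without guests, or when an owner allows guest channels.
        "reply": (not has_guests) or guests_allowed,
        # Workspace search depends only on whether guests are present.
        "search": not has_guests,
    }


# Changing the setting restores replies but leaves search unavailable.
print(guest_capabilities(has_guests=True, guests_allowed=True))
# → {'reply': True, 'search': False}
```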

## Too many or wrong responses

### Claude gave me a confident but wrong answer

**What you see**

Claude answered with certainty, and the answer is wrong or incomplete.

**What it means**

Claude can be wrong, including when it sounds certain. The most common wrong answer in Slack is an incomplete one, where Claude queried one source or one date range and reported the result as if it were the whole picture.

**How to resolve**

Before you share or act on a result, check the source links it posted, and ask it to show its work ("which channels did you search?" or "show me the query you ran"). If the answer is wrong, say so in the same thread with the correct answer; correcting it there is also how you steer the next attempt.

For numbers and facts that matter, the [definition-of-done habit](/docs/claude-tag/users/good-habits#give-every-task-a-definition-of-done) helps. Make "include the source for every figure" or "show me the query" part of the ask.

### Claude replies to every message in a thread

**What you see**

Claude answers messages in the thread that weren't addressed to it.

**What it means**

Once Claude is mentioned in a thread, it follows the whole conversation there and may reply to messages that weren't addressed to it.

**How to resolve**

Reply in the thread with an instruction such as "only respond when I @-mention you"; Claude follows that instruction for the rest of the thread.

### Claude replies in a channel without an @-mention

**What you see**

Someone posts a top-level message in the channel without mentioning Claude, and Claude replies to it in a thread.

**What it means**

The channel's [**How Claude participates**](/docs/claude-tag/users/when-claude-responds#turn-automatic-replies-on-or-off) setting lets Claude reply without an @-mention. **Respond automatically** is the default.

In a channel where someone has [told Claude which kinds of untagged messages to answer](/docs/claude-tag/users/when-claude-responds#what-claude-does-with-a-channel-message), it answers those kinds as well.

**How to resolve**

Set **How Claude participates** to **Only when @-mentioned** in the channel where the replies are appearing.

To do that from Slack, post `@Claude only respond in this channel when someone @-mentions you` at the channel's top level, not in a thread. Claude confirms the change, which applies to the whole channel rather than to you alone.

If Claude doesn't confirm the change, use the channel's Configure page:

1. Open the **Configure** link in the footer of any Claude reply in the channel.
2. Turn off the **Respond automatically** toggle.
3. Click **Save**.

If the Configure page says an admin has locked the channel's settings, ask an admin to [turn automatic replies off](/docs/claude-tag/users/when-claude-responds#turn-automatic-replies-on-or-off) for the channel.

To quiet a thread Claude has already posted in, reply in it with an instruction such as "only respond when I @-mention you".
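
The channel setting and the thread instruction act at different levels, so changing one may leave the other in effect. A rough sketch of when a reply is possible, where the channel setting governs messages outside the threads Claude is already part of; `may_reply` and its parameters are hypothetical, and custom rules for untagged messages are left out.

```python
def may_reply(
    mentioned: bool,
    top_level: bool,
    channel_auto: bool = True,          # "Respond automatically" is the default
    thread_followed: bool = False,      # Claude was mentioned or posted in this thread
    thread_mention_only: bool = False,  # someone said "only respond when I @-mention you"
) -> bool:
    """Hypothetical check: can Claude reply to this message?"""
    if mentioned:
        return True
    if top_level or not thread_followed:
        # The channel setting decides untagged messages outside threads Claude is part of.
        return channel_auto
    # Inside a thread it's part of, Claude follows along until told otherwise.
    return not thread_mention_only
```

A `True` result means Claude may reply, not that it always does.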

### I want to take back something I sent

**What you see**

You edited or deleted a message, but Claude still acts on the original.

**What it means**

Claude has already read the original. An edit reaches it as a new update in the thread, so it may or may not act on the change, and it never undoes work already in progress. A deleted reply doesn't reach Claude at all. If you delete the thread's first message instead, Claude stops working in that thread and the session closes.
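
One way to picture this is an append-only record of what the session has read: edits add to it, and nothing removes from it. The sketch below assumes that model; `ThreadSession` and its methods are hypothetical names, not part of Claude Tag.

```python
class ThreadSession:
    """Hypothetical append-only model of what a thread session has read."""

    def __init__(self, first_message_id: str, text: str) -> None:
        self.first_message_id = first_message_id
        self.seen = [text]
        self.is_open = True

    def on_reply(self, text: str) -> None:
        self.seen.append(text)

    def on_edit(self, new_text: str) -> None:
        # An edit arrives as a new update; the original stays in the record.
        self.seen.append(new_text)

    def on_delete(self, message_id: str) -> None:
        # Deleting the first message closes the session.
        if message_id == self.first_message_id:
            self.is_open = False
        # Deleting a reply changes nothing the session has already read.


session = ThreadSession("m1", "summarize the Q1 report")
session.on_edit("summarize the Q2 report")
print(session.seen)
# → ['summarize the Q1 report', 'summarize the Q2 report']
```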

**How to resolve**

Say so in a new reply ("ignore that, do X instead"), or start a fresh thread for a clean session.

### I want Claude to remove a message it posted

**What you see**

Claude posted a message in a conversation you're in, and you want it removed.

**What it means**

Claude can delete only messages that the conversation's current [session](/docs/claude-tag/concepts/glossary#session) posted, so it can't delete your messages, anyone else's, or a message it posted before that session started.

**How to resolve**

Ask in the thread where Claude posted the message ("`@Claude` delete that reply"). Claude deletes a message only when someone in the conversation explicitly asks it to.

Deleting a message this way has the following effects:

* The deletion is permanent.
* When the deleted message started a thread that has replies, Slack keeps the replies.
* Deleting the message from Slack doesn't remove it from the session's transcript. See [What Anthropic stores](/docs/claude-tag/concepts/data-lifecycle#what-anthropic-stores).
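
The conditions and effects above can be sketched together: a deletion needs an explicit request and a message from the current session, and it touches Slack but not the transcript. `Message`, `try_delete`, and the list-based stores are hypothetical stand-ins.

```python
from dataclasses import dataclass
from typing import Optional


@dataclass(frozen=True)
class Message:
    """Hypothetical message; session_id is None for messages people posted."""
    message_id: str
    session_id: Optional[str]


def try_delete(
    message: Message,
    current_session: str,
    explicitly_asked: bool,
    slack_messages: list,
) -> bool:
    """Remove the message from the Slack view if the rules above allow it."""
    if not explicitly_asked or message.session_id != current_session:
        return False
    # Only this message leaves Slack; replies and the transcript are untouched.
    slack_messages.remove(message)
    return True


post = Message("m1", session_id="s2")
reply = Message("m2", session_id=None)
slack = [post, reply]
transcript = [post, reply]  # a separate record that deletion never modifies
try_delete(post, current_session="s2", explicitly_asked=True, slack_messages=slack)
```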

### This conversation is too long for me to process

**What you see**

Claude posts in the thread:

> This conversation is too long for me to process and I couldn't finish this turn — please start a new thread to continue.

In a DM, the message ends with "Click *New Chat* in the top right to start a fresh session" instead.

**What it means**

The thread has grown past what one session can hold. It won't get any shorter, so retrying in the same thread can't work.

**How to resolve**

Start a new thread. You can paste a summary of where the previous one left off.

## Claude stopped mid-task

The messages in this section mean a session started and then stopped partway through. For most of them the work is still there, and the same thread picks up where it stopped. For a disconnect, work that existed only on the machine running the session can be lost. Each entry says whether anything needs redoing.

### I hit repeated API server errors

**What you see**

Claude posts in the thread:

> I hit repeated API server errors. I'll retry automatically in about 2 minutes — no need to do anything. Mention me to retry sooner.

The related messages that start "Claude is over capacity right now" and "I hit API rate limits" behave the same way. The wait Claude names grows with each retry.

If the retries run out, or the session isn't a thread session, the message instead ends with "and stopped after retrying. Mention me to continue." These two messages always ask you to mention Claude rather than wait for a retry:

* "The API request timed out and I stopped after retrying. Mention me to continue."
* "An API server error cut my last response short, so it may be incomplete. Mention me to continue."

**What it means**

The API serving the session returned repeated errors. The work isn't lost. When the message says Claude will retry automatically, the same conversation wakes again on its own, up to three times; a newer message from you in the thread cancels the pending retry.
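
The behavior described above (up to three retries, a growing wait, and cancellation by a newer message) can be sketched as a bounded retry loop. The function and callback names are hypothetical; this page says only that the wait starts at about 2 minutes and grows, so the length of each wait is left to the `wait` callback.

```python
from typing import Callable

MAX_RETRIES = 3     # up to three automatic retries


def run_with_retries(
    attempt: Callable[[], bool],        # True when the turn succeeds
    newer_message: Callable[[], bool],  # True if you posted while it waited
    wait: Callable[[int], None],        # waits before the given retry number
) -> str:
    """Hypothetical model of the automatic retry behavior."""
    if attempt():
        return "done"
    for retry in range(1, MAX_RETRIES + 1):
        wait(retry)
        # A newer message cancels the pending retry.
        if newer_message():
            return "retry cancelled"
        if attempt():
            return "done"
    return "stopped after retrying"


# Record the retry numbers instead of sleeping, with an attempt that always fails.
retries = []
print(run_with_retries(lambda: False, lambda: False, retries.append), retries)
# → stopped after retrying [1, 2, 3]
```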

**How to resolve**

If the message says Claude will retry automatically, you don't need to do anything; wait for the retry. Mention Claude in the same thread if you want it to retry sooner, or when the message asks you to.

### I hit API rate limits

**What you see**

Claude posts in the thread:

> I hit API rate limits. I'll retry automatically in about 2 minutes — no need to do anything. Mention me to retry sooner.

When the retries run out, the message is "I hit API rate limits and stopped after retrying. Wait a moment, then mention me to continue."

**What it means**

The Claude API rate-limited your organization's traffic partway through the turn. The work isn't lost. Rate limits are about momentary request rate, not accumulated usage: a single task makes many API requests in short bursts, so this can appear on an organization's very first request. It isn't the channel spend limit, and it doesn't mean anything is misconfigured.
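
To see why a first task can hit a limit that hours of steady use never do, consider a generic sliding-window rate limiter. This is an illustration only: the technique, the class name, and the numbers (5 requests per 10 seconds) are assumptions, not the Claude API's actual limits or algorithm.

```python
from collections import deque


class SlidingWindowLimiter:
    """Hypothetical limiter: allows max_requests per window_s seconds."""

    def __init__(self, max_requests: int, window_s: float) -> None:
        self.max_requests = max_requests
        self.window_s = window_s
        self.recent = deque()  # timestamps of accepted requests

    def allow(self, now: float) -> bool:
        # Forget requests older than the window; total history doesn't count.
        while self.recent and now - self.recent[0] >= self.window_s:
            self.recent.popleft()
        if len(self.recent) >= self.max_requests:
            return False
        self.recent.append(now)
        return True


# A brand-new caller sends 8 requests in under a second.
burst = SlidingWindowLimiter(max_requests=5, window_s=10)
burst_accepted = sum(burst.allow(i * 0.1) for i in range(8))

# Another caller sends 100 requests, one every 3 seconds.
steady = SlidingWindowLimiter(max_requests=5, window_s=10)
steady_accepted = sum(steady.allow(i * 3) for i in range(100))

print(burst_accepted, steady_accepted)
# → 5 100
```

The small burst is limited while the much larger steady load isn't, and waiting out the window clears the limit.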

**How to resolve**

Wait for the automatic retry, or wait a moment and mention Claude in the same thread; it picks up where it stopped. If the message recurs constantly across channels, your organization's sustained traffic is above its rate limits; an admin can stagger heavy use or contact your organization's account team about limits.

If your message mentions a spend limit instead, that's a different problem; see [You've reached a Claude Tag spend limit](#you%E2%80%99ve-reached-a-claude-tag-spend-limit).

### This request needs usage credits that aren't available

**What you see**

Claude posts in the thread:

> This request needs usage credits that aren't available and I couldn't finish this turn. Enable or purchase usage credits in claude.ai, then mention me to retry.

**What it means**

Your organization's usage credit balance can't cover the request, so the turn stopped. The session is still there.

**How to resolve**

An admin enables or purchases usage credits in claude.ai for your organization. Once that's done, mention Claude in the same thread to retry (adding credits doesn't restart the work on its own). The retry continues with the thread's conversation and context. [What survives between replies](/docs/claude-tag/concepts/how-it-works#what-survives-between-replies) covers what else carries over.

### Claude couldn't clone a repository for this session

**What you see**

Claude posts in the thread:

> Claude couldn't clone a repository for this session. This can be temporary (for example a GitHub rate limit) — mention Claude in this thread to retry in a few minutes. If it keeps happening, this session may lack access to a repository it needs, or its credentials or integration may need to be reconnected.

**What it means**

The clone failed when the session started. A one-off failure is transient; the same repository failing every time usually means it isn't granted for this channel, or the connection it depends on needs to be reconnected.

**How to resolve**

Wait a few minutes, then mention Claude in the same thread to retry. If the same repository fails every time, send your admin [the GitHub access entry](/docs/claude-tag/admins/troubleshooting#github-doesn%E2%80%99t-work-in-this-channel).

### I got disconnected partway through

**What you see**

In the thread, Claude posts a message that begins "I got disconnected partway through and may not have finished" or "I lost my connection". The rest of the message either says that Claude is recovering on its own and how long to wait before mentioning it, or asks you to mention it so it can start again.

A disconnect message appears in a thread where you're working with Claude, including a direct-message thread; Claude doesn't post one in a channel it's only watching or from a routine.

If the machine running the session comes back, Claude removes the disconnect message from the thread, and there's nothing for you to do. If Claude restarts on a fresh machine instead, it edits the disconnect message to:

> I've restarted on a fresh machine. Uncommitted changes from before the restart may not have carried over, so I'll re-check my work before continuing. No need to mention me.

**What it means**

The machine running this thread's session, the sandbox Claude works in, stopped partway through a turn, so the step Claude was on may not have finished. The thread's conversation is intact, and so is work Claude pushed to a branch, opened as a pull request, or posted into the thread. Files and drafts that existed only on the machine that stopped may not carry over to a fresh one. The entry [Claude lost work it created earlier](#claude-lost-work-it-created-earlier) describes the same kind of loss.

**How to resolve**

If the message says how long to wait, wait that long. If Claude hasn't posted in the thread by then, or if the message asks you to mention Claude, mention `@Claude` in the same thread. Claude runs the interrupted step again, so check the files and drafts from before the disconnect and ask Claude to redo anything that's missing.

If the message says there's no need to mention Claude, wait for Claude to post in the thread. Claude re-checks its earlier work, then continues.

If a disconnect message comes back after you mention Claude, the problem hasn't cleared yet. Wait a few minutes, then mention Claude in the thread again.

### Something went wrong and I couldn't finish this turn

**What you see**

Claude posts in the thread:

> Something went wrong and I couldn't finish this turn. Mention me to retry.

The related message "The API rejected the request as invalid, so I couldn't finish this turn. Mention me to retry." behaves the same way.

**What it means**

This is the catch-all for a turn that stopped mid-task. The error didn't match any of the more specific messages in this section, so the cause varies. If the message says "Something went wrong starting a session. Try again in a moment." instead, the session never started; the retry is the same either way.

**How to resolve**

Mention Claude in the same thread to retry; it picks up where it stopped. If the message repeats on every retry, [give feedback](https://support.claude.com) from the thread where it happened.

## Lost or stale work

### Claude lost work it created earlier

**What you see**

Claude can't find files or drafts it made earlier in the thread.

**What it means**

The isolated workspace where Claude works on a thread is recycled after a period of inactivity. Work that was pushed to a branch, opened as a pull request, or posted into the thread survives. Files that existed only inside that workspace don't, and Claude will need to recreate them.
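
Whether an item survives depends only on where copies of it live. A minimal sketch of that rule, with hypothetical file names and location labels:

```python
# Locations that outlast the workspace, per the description above.
DURABLE = {"branch", "pull_request", "thread"}


def at_risk(artifacts: dict) -> list:
    """Return items with no copy outside the workspace (hypothetical helper).

    artifacts maps each item's name to the set of places it's stored.
    """
    return sorted(name for name, places in artifacts.items() if not places & DURABLE)


work = {
    "fix.py": {"workspace", "branch"},
    "summary.md": {"workspace", "thread"},
    "draft.md": {"workspace"},
}
print(at_risk(work))
# → ['draft.md']
```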

**How to resolve**

Ask Claude to recreate the file. For long-running work, ask it to commit and push early, or to post drafts into the thread as it goes, so nothing lives only in that workspace. The [definition-of-done habit](/docs/claude-tag/users/good-habits#give-every-task-a-definition-of-done) helps here. Make "push the branch" or "post the file" part of the task.

### My old thread stopped working, but new threads are fine

**What you see**

A thread created a while ago fails the same way on every retry, while new threads work.

**What it means**

A thread keeps the skills, plugins, and custom instructions it started with, so a thread created weeks ago can fall out of step with your organization's current setup, even though new threads work. Retrying in the same thread will usually keep failing the same way.

**How to resolve**

Send [`@Claude !restart`](/docs/claude-tag/users/commands#restart-a-stuck-or-wrong-context-session) in the thread. It archives the stuck session and starts a fresh one with your organization's current configuration, and the fresh session still reads the thread.

Starting a new thread and restating your request also works; paste a link to the old thread so Claude picks up the context.
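
Both fixes work for the same reason: a new session picks up the current configuration, while a retry reuses the old one. A minimal sketch, assuming each session copies the configuration when it starts; `Thread`, the config keys, and the skill names are hypothetical.

```python
import copy


class Thread:
    """Hypothetical thread whose session keeps its starting configuration."""

    def __init__(self, org_config: dict) -> None:
        self.messages = []
        # Assumption: the session takes a private copy at start.
        self.config = copy.deepcopy(org_config)

    def restart(self, org_config: dict) -> None:
        # A fresh session copies the current configuration; messages stay readable.
        self.config = copy.deepcopy(org_config)


org = {"skills": ["report-v1"], "plugins": [], "instructions": "be brief"}
old_thread = Thread(org)
org["skills"] = ["report-v2"]       # the organization's setup changes later
print(old_thread.config["skills"])  # → ['report-v1']
old_thread.restart(org)
print(old_thread.config["skills"])  # → ['report-v2']
```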

### Claude picked the wrong repository

**What you see**

Claude started working in a repository you didn't mean.

**What it means**

The request didn't name a repository, so Claude picked one from the channel's grants.

**How to resolve**

Start a new thread with the right one named in your first message, for example "in `acme/data-pipeline`, fix the failing import." Naming the repository up front is also how you prevent this. If you need another repository mid-thread, ask Claude to add it ("add acme/data-pipeline") and confirm with the **Confirm** button it posts; if the repository isn't allowed for this channel, Claude tells you after you confirm.

### Claude forgot instructions I gave it before

**What you see**

Something you told Claude earlier doesn't stick in later threads.

**What it means**

Claude decides what's worth saving to channel memory, so it may not have kept something you said in passing.

**How to resolve**

To make an instruction stick, say so explicitly, as in `remember for this channel: always post reports as a table`. Keep saved instructions short; the per-channel memory budget is limited, and long entries crowd out everything else. For longer playbooks, store them in a repository Claude can read.

Verify what stuck by asking what it remembers about the channel. See [What Claude Tag remembers](/docs/claude-tag/users/memory).

### A session link Claude posted shows a not-found page

**What you see**

You open a link to a session on claude.ai that Claude posted in Slack, such as the "open the session" link in a routine's completion message, and claude.ai shows a not-found page instead of the session.

**What it means**

A session Claude ran from a channel belongs to Claude's own identity rather than to the person who asked, so claude.ai shows it only to accounts in the Claude organization paired with the workspace, and then only to people who could see the conversation in Slack. Any workspace member can open a session from a public channel; a session from a private channel opens only for members of that channel and the person who started it. Anyone else sees a not-found page rather than a permission error.

**How to resolve**

Sign in to claude.ai with the account that belongs to the organization paired with your workspace. claude.ai matches you to your Slack identity through a connected Slack account or, failing that, through the email address on your Claude account. If your Claude email differs from your Slack email, connect your Slack account first: DM `@Claude` and it prompts you. If the session came from a private channel, ask to be added to the channel.
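
The visibility and identity-matching rules above can be sketched as one check. `Account`, `Session`, `can_open`, and the email-to-ID directory are hypothetical names; treating that directory as the list of workspace members is an assumption.

```python
from dataclasses import dataclass, field
from typing import Optional


@dataclass
class Account:
    """Hypothetical claude.ai account."""
    org: str
    email: str
    connected_slack_id: Optional[str] = None


@dataclass
class Session:
    """Hypothetical session run from a channel."""
    private: bool
    started_by: str
    channel_members: set = field(default_factory=set)


def can_open(account: Account, session: Session, paired_org: str, directory: dict) -> bool:
    """False corresponds to the not-found page. directory maps email to Slack ID."""
    if account.org != paired_org:
        return False
    # Prefer the connected Slack account; fall back to matching by email.
    slack_id = account.connected_slack_id or directory.get(account.email)
    # Assumption: the directory lists every workspace member.
    if slack_id not in directory.values():
        return False
    if not session.private:
        return True
    return slack_id in session.channel_members or slack_id == session.started_by
```

In this model, an account whose email doesn't match Slack fails even for a public channel until its Slack account is connected.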

## Access and connections

### A connection my admin added isn't showing up

**What you see**

Your admin added a connection, but Claude in your thread says it doesn't have it.

**What it means**

Claude isn't told about a connection added after its session started, so it doesn't list or offer the new service, even though the connection is usable.

**How to resolve**

Ask Claude to use the service by name; the connection works even though Claude didn't announce it. Or start a new thread, which picks up the connection on its own. For a scheduled job that's missing a connection, edit or recreate the schedule. If the fix worked, asking `@Claude what can you access from this channel?` in a new thread lists the connection.

### Claude says it can't access a channel it read before

**What you see**

One reply surfaces findings from a channel, and a later one says "I can't access that channel." Or Claude says it can't read a private channel it's a member of when you ask from another channel.

**What it means**

This usually doesn't mean access changed.

Claude can search a public channel without being a member, but it can't read the channel directly until it's invited. A search can therefore surface the channel's messages while a direct read of the same channel fails.

For a private channel, membership isn't the issue. A private channel is readable only from inside it. Even when Claude is a member, it can't read that channel from any other channel or DM.
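
The public and private rules above can be sketched side by side. `channel_access` and its parameters are hypothetical names; the sketch assumes no guest restrictions and doesn't model search for private channels.

```python
def channel_access(private: bool, claude_is_member: bool, asked_inside: bool) -> set:
    """Hypothetical summary of what Claude can do with a target channel."""
    if private:
        # Readable only from inside the channel, and only as a member.
        # Assumption: search isn't modeled for private channels.
        return {"read"} if claude_is_member and asked_inside else set()
    # Public channels are searchable without membership.
    access = {"search"}
    if claude_is_member:
        access.add("read")
    return access


# A member of a private channel, asked from somewhere else, still can't read it.
print(channel_access(private=True, claude_is_member=True, asked_inside=False))
# → set()
```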

**How to resolve**

For a public channel Claude needs to read directly, invite it with `/invite @Claude` in that channel, then ask again in a new thread.

For a private channel, ask in that channel itself, inviting Claude there first if it isn't a member. An invite lets Claude work inside the private channel, but doesn't make the channel readable from anywhere else.

### Claude says it can't reach a tool or service

**What you see**

Claude says it has no connection for a service you expected it to reach.

**What it means**

The channel likely hasn't been given a connection for that service; see [what each connection adds](/docs/claude-tag/admins/add-connections).

**How to resolve**

Ask your admin to add one for this channel and send them [the connection scope entry](/docs/claude-tag/admins/troubleshooting#a-connection-works-in-one-channel-but-not-another). Once they have, ask Claude to use the service by name, or start a new thread, which picks up the connection on its own. If the fix worked, asking `@Claude what can you access from this channel?` in a new thread lists the service.

### A connector works on claude.ai but not in Slack

**What you see**

A connector you use on claude.ai is missing when you work with Claude in Slack, or Claude says it has no access to that service.

**What it means**

Where you message Claude determines which connectors apply. A channel session uses the connections an admin attached to it. Claude can also [use your personal connectors there](/docs/claude-tag/concepts/personal-connectors) for your own tasks, after you allow it. A one-to-one DM runs on your own claude.ai account and uses that account's connectors.

You set up and authenticate connectors on claude.ai; Slack has no connector settings of its own. The [settings map](/docs/claude-tag/concepts/settings-map) covers every settings surface.
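
A minimal sketch of which connectors apply where, assuming only the rules in this entry. The function, its parameters, and the connector names are hypothetical.

```python
def connectors_in_effect(
    surface: str,
    channel_connections: set[str],
    personal_connectors: set[str],
    personal_allowed: bool = False,
) -> set[str]:
    """Hypothetical summary of which connectors apply; not a real API.

    personal_allowed is True when the task is your own and you allowed
    Claude to use your personal connectors in the channel.
    """
    if surface == "dm":
        # A one-to-one DM uses only your own claude.ai account's connectors.
        return set(personal_connectors)
    if surface == "channel":
        # A channel starts from the connections an admin attached.
        available = set(channel_connections)
        if personal_allowed:
            available |= personal_connectors
        return available
    raise ValueError(f"unknown surface: {surface}")


admin_added = {"team-service"}  # hypothetical names
mine = {"my-service"}

print(sorted(connectors_in_effect("channel", admin_added, mine)))        # ['team-service']
print(sorted(connectors_in_effect("channel", admin_added, mine, True)))  # ['my-service', 'team-service']
print(sorted(connectors_in_effect("dm", admin_added, mine)))             # ['my-service']
```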

**How to resolve**

For a channel, ask your admin to [add a connection](/docs/claude-tag/admins/add-connections) for the service. Claude can also use your [personal connectors](/docs/claude-tag/concepts/personal-connectors) for your own tasks in the channel, after you allow it.

For a DM, work through these in order:

1. Check that your Claude account is connected. DM `@Claude` and it prompts you to connect if it isn't.
2. Check that the connector is in [your connectors](https://claude.ai/customize/connectors/yours) on claude.ai and doesn't ask you to connect it.
3. For a custom connector on a Team or Enterprise plan, an Owner adds it to the organization before you can connect it; see [add a connector by URL](/docs/connectors/custom/add-unlisted#add-a-connector-by-url).
4. After connecting or reconnecting the connector on claude.ai, send Claude a new top-level direct message. A session loads its connectors when it starts, so your existing DM threads keep the set they started with and don't pick up the change.

### Claude says it needs Claude Opus 5 to use my personal connectors

**What you see**

You ask Claude in a channel to do something that needs one of your [personal connectors](/docs/claude-tag/concepts/personal-connectors). Claude replies that it can't, because your Claude organization has turned off Claude Opus 5, which it needs to use your personal connectors in Slack.

**What it means**

Tasks that use your personal connectors need Claude Opus 5 turned on for your organization, whichever model your thread runs on. Claude uses Claude Opus 5 for the checks it runs on those tasks. On the Enterprise plan, admins can turn a model off for the whole organization. While Claude Opus 5 is off, Claude declines these tasks and keeps doing other work in the channel.
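
A small sketch of that dependency, assuming only the behavior described in this entry: the organization setting gates personal-connector tasks, and the thread's own model plays no part in the decision. The function and the model name `thread-model` are hypothetical.

```python
from typing import Optional


def model_for_task(
    uses_personal_connectors: bool, opus_5_enabled: bool, thread_model: str
) -> Optional[str]:
    """Hypothetical gate: the model the thread runs on, or None if Claude declines."""
    if uses_personal_connectors and not opus_5_enabled:
        # The checks on these tasks need Claude Opus 5, so Claude declines.
        return None
    # Otherwise the thread keeps the model it was already using.
    return thread_model


print(model_for_task(True, False, "thread-model"))   # None
print(model_for_task(False, False, "thread-model"))  # thread-model
print(model_for_task(True, True, "thread-model"))    # thread-model
```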

**How to resolve**

Ask your admin to turn Claude Opus 5 back on for your organization, and send them [the admin controls for personal connectors](/docs/claude-tag/concepts/personal-connectors#admin-controls-for-personal-connectors). Once it's on, ask Claude again in the thread. Your thread keeps running on the model it was already using.

### Claude says it has no internet access or can't open a link

**What you see**

You paste a URL or ask Claude to read a page, and it says the website isn't allowed, the request was blocked, or it lacks internet access. It may find the same page with web search and still not open the link.

**What it means**

Searching and opening a page take different paths. Web search runs on Anthropic's servers and needs no setup, and a search brings back content from the pages it matches, so Claude can often answer from what the search returned. Opening a URL happens from the channel's sandbox, the isolated workspace where Claude runs, and the sandbox reaches only websites your organization's setup allows; the web search setting has no effect on that.
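
The two paths can be sketched as independent checks. The function and parameters are hypothetical.

```python
def paths_to_page(web_search_on: bool, site_allowed: bool) -> list[str]:
    """Hypothetical model of the ways Claude could get a page's content."""
    paths = []
    if web_search_on:
        # Search runs outside the sandbox, so the allowed websites don't apply.
        paths.append("search")
    # Opening a URL ignores the search setting.
    if site_allowed:
        paths.append("open")
    return paths


print(paths_to_page(True, False))  # ['search']
print(paths_to_page(True, True))   # ['search', 'open']
print(paths_to_page(False, True))  # ['open']
```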

**How to resolve**

Send your admin the link you tried to open along with [the blocked host entry](/docs/claude-tag/admins/troubleshooting#claude-says-a-host-isn%E2%80%99t-allowed-or-it-can%E2%80%99t-reach-the-internet). While you wait, ask Claude to search for the page instead; a search often brings back enough of the content to answer. Once your admin has allowed the website, retry; if it's still blocked, start a new thread.

### Claude can't connect over SSH

**What you see**

Claude reports it can't reach a host over SSH, or a database's native protocol times out.

**What it means**

[Agent Proxy](/docs/claude-tag/concepts/agent-identity#agent-proxy) carries HTTP and HTTPS only. A protocol that isn't HTTP, such as SSH or a database's native wire protocol, can't cross the proxy to any host, so this isn't a connection your admin can add.
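
One quick way to tell whether an endpoint can cross the proxy at all is to look at its URL scheme. This sketch assumes the scheme reflects the protocol in use; the function and the `example.com` addresses are hypothetical.

```python
from urllib.parse import urlparse

# Agent Proxy carries HTTP and HTTPS only.
PROXIED_SCHEMES = {"http", "https"}


def can_cross_proxy(endpoint: str) -> bool:
    """Hypothetical check; assumes the URL scheme names the protocol."""
    return urlparse(endpoint).scheme in PROXIED_SCHEMES


print(can_cross_proxy("https://api.example.com/v1/rows"))       # True
print(can_cross_proxy("ssh://host.example.com"))                # False
print(can_cross_proxy("postgresql://db.example.com:5432/app"))  # False
```

A `True` result means only that the protocol fits; your organization's setup still has to allow the host.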

**How to resolve**

If the service exposes an HTTP API, ask your admin to [add a connection](/docs/claude-tag/admins/add-connections) for that instead.

### You've reached a Claude Tag spend limit

**What you see**

Claude posts one of these messages in the thread.

**Claude Tag spend limit**

> You've reached a Claude Tag spend limit. A Claude.ai organization owner can raise it in Claude.ai admin settings. Once the limit is raised, mention me to retry.

Before you hit the limit, Claude can post a heads-up that starts "Heads up — your organization has used *N%* of its monthly Claude Tag spend limit." for the organization limit, or "Heads up — this channel has used *N%* of its monthly Claude Tag spend limit." for a channel limit.

**Your individual extra usage limit**

In a one-to-one DM, usage is billed to your seat. When your own extra usage limit is the cap, Claude posts:

> You've reached your individual extra usage limit, so I couldn't finish this turn. A Claude.ai organization owner can raise your limit in Claude.ai admin settings (Usage), or it resets when your next usage period starts. Once either happens, mention me to retry.

**Organization extra usage limit**

In a DM or a channel, when your organization's extra usage limit is the cap rather than a Claude Tag spend limit, Claude posts:

> Your organization has reached its extra usage spend limit, so I couldn't finish this turn. A Claude.ai organization owner can raise it in Claude.ai admin settings (Usage), or it resets when the next usage period starts. Once either happens, mention me to retry.

**What it means**

Usage hit a cap. For the **Claude Tag spend limit** message, the cap is a spend limit an admin set, either for the whole organization or [for this channel](/docs/claude-tag/admins/restrict-access#set-spend-limits), and the message reads the same for both. For the other two messages, the cap is your own or your organization's extra usage limit.

A rate limit looks similar but is a different problem, and raising the spend limit doesn't clear it. If your message instead says "That message didn't get through to Claude." or begins "Rate-limited delivering that message", requests arrived faster than Claude could accept them at that moment. Wait a few seconds, then send your message again.

**How to resolve**

* For the **Claude Tag spend limit** message, ask your admin to raise the limit; they do so at [`claude.ai/admin-settings/usage/claude-tag`](https://claude.ai/admin-settings/usage/claude-tag). Your admin here is whoever manages your organization's Claude account at claude.ai, not necessarily your Slack administrator.
* For the **Your individual extra usage limit** and **Organization extra usage limit** messages, ask a claude.ai organization owner to raise the limit in the claude.ai admin settings under **Usage**, or wait for it to reset when the next usage period starts.

Once the limit is raised or the period resets, mention Claude in the same thread to retry.
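
The opening words of each message are enough to tell these cases apart. This sketch maps them to a next step, assuming the messages start exactly as quoted in this entry; the function and the short action labels are hypothetical.

```python
# Opening words quoted in this entry, paired with hypothetical action labels.
NEXT_STEP = [
    ("You've reached a Claude Tag spend limit", "raise spend limit"),
    ("You've reached your individual extra usage limit", "raise usage limit or wait for reset"),
    ("Your organization has reached its extra usage spend limit", "raise usage limit or wait for reset"),
    ("That message didn't get through to Claude.", "wait a few seconds and resend"),
    ("Rate-limited delivering that message", "wait a few seconds and resend"),
]


def next_step(message: str) -> str:
    """Hypothetical lookup from a posted message to its next step."""
    # Normalize curly apostrophes in case the text was copied with them.
    text = message.strip().replace("\u2019", "'")
    for opening, step in NEXT_STEP:
        if text.startswith(opening):
            return step
    return "not a limit message"


print(next_step("You've reached a Claude Tag spend limit."))  # raise spend limit
print(next_step("Rate-limited delivering that message"))      # wait a few seconds and resend
```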

### Can't access this organization when I connect my Claude account

**What you see**

You select **Connect Claude account** in Slack, and the claude.ai page that opens is titled **Can't access this organization**, with this message:

> You don't have access to this organization or it doesn't meet the requirements for Claude for Slack. Contact your organization admin to request access.

**What it means**

Your Slack workspace is connected to a Claude organization, and the connect link opens claude.ai already pointed at that organization. You most often see this page because the browser that opened the link is signed in to a claude.ai account that isn't a member of that organization.

**How to resolve**

1. Check the address after **Signed in as**. If it isn't your work claude.ai account, select **Sign in with a different account** on that page, sign in with your work account, then select **Connect Claude account** in Slack again.
2. If the address is already your work account, ask your Claude admin to check that you're a member of the organization, then select **Connect Claude account** again.

## DMs aren't working

One-to-one DMs run on your own Claude account rather than the organization's agent. To use them, you need either a seat that includes Claude Code or, on the Enterprise plan, Cowork access on a **Standard** seat or a usage-based **Chat** seat. DMs also use the connectors on your own Claude account rather than the channel connections. If channels work but DMs don't, first check that your Claude account is connected; DM `@Claude` and it prompts you to connect if it isn't.
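
The seat requirement can be sketched as a single condition. This illustration assumes that Cowork access is required on both Enterprise seat types; the function, its parameters, and the plan and seat labels are hypothetical.

```python
def qualifies_for_dms(
    seat_includes_claude_code: bool, plan: str, seat: str, has_cowork_access: bool
) -> bool:
    """Hypothetical check of the seat rule for one-to-one DMs."""
    if seat_includes_claude_code:
        return True
    # Assumption: Cowork access is needed on either Enterprise seat type.
    return (
        plan == "enterprise"
        and has_cowork_access
        and seat in {"standard", "usage-based chat"}
    )


print(qualifies_for_dms(True, "team", "any", False))              # True
print(qualifies_for_dms(False, "enterprise", "standard", True))   # True
print(qualifies_for_dms(False, "enterprise", "standard", False))  # False
print(qualifies_for_dms(False, "team", "standard", True))         # False
```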

### I get an environment error in a DM

**What you see**

Claude replies in the DM:

> I couldn't find a Claude Code environment for your account. Set one up at claude.ai/code and try again.

**What it means**

One-to-one DMs run on your own claude.ai account rather than the organization's setup, which is why this message appears in DMs and not in channels. It's usually a brief lookup failure rather than a missing environment.

**How to resolve**

1. Mention Claude again; the retry usually clears it.
2. If it keeps happening, the environment your account is set to use may no longer be available; check it at [`claude.ai/code`](https://claude.ai/code).

If a channel (not a DM) shows session-start failures that mention an environment, send your admin [the environment scope entry](/docs/claude-tag/admins/troubleshooting#channel-sessions-use-the-wrong-environment-or-can%E2%80%99t-find-one).

### Your Claude account is connected, but it doesn't have access in this organization

**What you see**

Claude replies in the DM:

> Your Claude account is connected, but it doesn't have access in this organization yet, usually because it needs a seat that includes Claude Code. A Claude admin can add one in your organization's settings. Once they do, mention me here and I'll pick this back up.

The Claude app's **Messages** tab and Slack's assistant panel both count as DMs even though neither looks like one, so this message can appear when you thought you were using a channel.

**What it means**

Your seat doesn't qualify for one-to-one DMs. To qualify, you need either a seat that includes Claude Code or, on the Enterprise plan, Cowork access on a **Standard** seat or a usage-based **Chat** seat. Mentioning `@Claude` in a real channel doesn't depend on your seat type and keeps working.

**How to resolve**

Channels keep working while you wait, so mention `@Claude` there if you need an answer now. Then ask your admin (whoever manages your organization's Claude account at claude.ai) about your seat assignment; the [admin entry on this message](/docs/claude-tag/admins/troubleshooting#your-claude-account-is-connected-but-it-doesn%E2%80%99t-have-access-in-this-organization) covers the fix.

### Your Claude admin has disabled sending direct messages to Claude

**What you see**

Claude replies when you DM it or mention it in a group DM:

> Your Claude admin has disabled sending direct messages to Claude.

**What it means**

DMs are turned off organization-wide, which covers group DMs too.

**How to resolve**

Use a channel instead, or ask an Owner of your Claude organization to [turn DMs back on](/docs/claude-tag/admins/restrict-access#allow-or-disable-direct-messages).

### Group DMs aren't supported yet

**What you see**

Claude replies in the group DM:

> Group DMs aren't supported yet. Try a channel or a 1:1 DM instead.

**What it means**

Claude can't answer in this group DM. These are the usual causes:

* The group DM includes someone from another company, through Slack Connect.
* Your company uses Slack Enterprise Grid, and the people in the group DM share no workspace.
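
Both causes come down to who is in the conversation, as in this minimal sketch. It assumes "share no workspace" means no single workspace is common to everyone; the `Member` type, the function, and the company and workspace names are hypothetical.

```python
from dataclasses import dataclass


@dataclass(frozen=True)
class Member:
    """Hypothetical record of one person in the group DM."""
    company: str
    workspaces: frozenset[str]


def likely_causes(members: list[Member], my_company: str, enterprise_grid: bool) -> list[str]:
    """Return the usual causes that match; expects at least one member."""
    causes = []
    if any(member.company != my_company for member in members):
        causes.append("Slack Connect")
    # Assumption: the members need at least one workspace in common.
    shared = frozenset.intersection(*(member.workspaces for member in members))
    if enterprise_grid and not shared:
        causes.append("no shared workspace")
    return causes


group = [
    Member("acme", frozenset({"sales"})),
    Member("acme", frozenset({"engineering"})),
]
print(likely_causes(group, "acme", enterprise_grid=True))  # ['no shared workspace']
```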

**How to resolve**

Ask Claude in a channel or a one-to-one DM instead. If you're an admin, [Group DMs](/docs/claude-tag/admins/restrict-access#group-dms) explains how a group DM's members, and the way Slack shares it, can change whether Claude answers.

### Agents can only be added at the start of direct messages

**What you see**

You mention `@Claude` in a DM you already have with someone else. Slack shows this notice, and Claude doesn't reply:

> Agents can only be added at the start of direct messages.

**What it means**

Slack adds an agent such as Claude to a DM only when the DM is created, so your mention never reaches Claude. The rule is Slack's rather than a Claude setting, so your Claude admin can't change it.

**How to resolve**

Choose where to continue with Claude:

* **In a private channel with the same people**: Slack's notice offers to move this conversation to a private channel that includes Claude. Take that option, then mention `@Claude` in the new channel. If Claude doesn't answer there, or answers with a setup notice, see [Mentioning @Claude does nothing at all](#mentioning-@claude-does-nothing-at-all).
* **In a one-to-one DM**: message Claude directly.

## Related resources

* [Control when Claude Tag responds](/docs/claude-tag/users/when-claude-responds): what makes Claude reply without an @-mention, and the controls that turn those replies off
* [How Claude Tag works](/docs/claude-tag/concepts/how-it-works): why behavior differs by channel and thread
* [Give feedback](https://support.claude.com): report a bug from the thread where it happened