# Use case library
Source: https://claude.com/docs/claude-tag/users/use-cases

Common kinds of work that teams hand to Claude Tag in Slack, each with prompts to paste. The library covers triage, catch-up, docs and tickets, project tracking, data, deals, monitoring, and bug fixes.

Each use case below links to a page with prompts to paste, the connections it needs, and how to set it up to [run on a schedule or watch the channel](/docs/claude-tag/users/proactivity) so you don't have to ask each time.

> [!NOTE]
>
> If typing `@Claude` doesn't show **Claude** with an **APP** badge, the Claude app isn't installed in your Slack workspace; ask your Slack admin to install it. If the mention sends but Claude doesn't reply, ask your Claude organization admin to enable Claude Tag for the channel and send them the [setup guide](/docs/claude-tag/admins/setup-overview).

## All use cases

| Use case | Who it's for | What Claude does | Connections needed |
| :- | :- | :- | :- |
| [Catch up](/docs/claude-tag/users/use-cases/catch-up) | Anyone | Summarizes a thread, a channel, or what's waiting on you | Nothing |
| [Work from your own channel](/docs/claude-tag/users/use-cases/your-own-channel) | Anyone | Answers scratch questions, digests channels you don't follow, and chases what you said you'd do | Nothing (issue tracker or GitHub optional) |
| [Triage requests](/docs/claude-tag/users/use-cases/triage-requests) | Support, ops, IT, any intake channel | Answers what it can, flags duplicates, routes the rest, rolls up themes | Nothing (issue tracker optional for filing) |
| [Turn threads into docs and tickets](/docs/claude-tag/users/use-cases/create-artifacts) | Anyone | Produces a decision doc, status memo, ticket, send-ready reply, or hosted web page from a discussion | Nothing (Drive or issue tracker optional) |
| [Track projects and chase approvals](/docs/claude-tag/users/use-cases/track-projects) | PMs, leads, anyone running a project channel | Posts standing status digests; follows up on stalled sign-offs | Nothing (issue tracker optional) |
| [Find answers in your docs](/docs/claude-tag/users/use-cases/find-answers) | Anyone | Looks up policies, runbooks, prior decisions; replies with the source | Google Drive, Notion, or Confluence |
| [Review documents against a checklist](/docs/claude-tag/users/use-cases/review-documents) | Ops, compliance, anyone reviewing against criteria | Checks documents in a connected tool against a checklist or policy; posts findings per item | Google Drive, Notion, or Confluence |
| [Answer data questions](/docs/claude-tag/users/use-cases/answer-data-questions) | Analysts, data-adjacent teams | Runs warehouse queries and returns charts, or builds charts from Slack history alone | BigQuery, Snowflake, or Redshift (charts from Slack history need none) |
| [Fix bugs](/docs/claude-tag/users/use-cases/fix-bugs) | Engineering | Reproduces the bug, opens a draft PR, follows CI to green | GitHub (Datadog, Sentry optional) |
| [Work with GitHub](/docs/claude-tag/users/use-cases/work-with-github) | Engineering, anyone with repository questions | Answers repository questions in-thread, watches pull requests for you, turns postponed chores into draft PRs | GitHub |
| [Watch monitors and alerts](/docs/claude-tag/users/use-cases/watch-monitors) | On-call, SRE | Checks dashboards on a schedule; investigates alerts before anyone asks | Datadog, Sentry, or PagerDuty |
| [Pull deal and account state](/docs/claude-tag/users/use-cases/pull-deal-state) | Sales, customer success | Answers account questions in-thread, prepares pre-call briefs, posts a weekly pipeline digest | Salesforce, HubSpot, or Gong |
| [Claude Tag for marketing teams](/docs/claude-tag/users/use-cases/marketing-team) | Marketing | Answers policy questions from team docs, drafts from campaign threads, checks lead state, posts a weekly metrics digest | HubSpot or Salesforce, plus Google Drive, Notion, or Confluence; BigQuery or Snowflake for the metrics digest (varies by recipe) |

## Use cases by connection

A connection is a tool an admin has linked for the channel. Each one adds a category of work; ask `@Claude what can you access from this channel?` to see which connections your channel has.

| Connection | Examples | What it adds |
| :- | :- | :- |
| Knowledge and docs | Google Drive, Notion, Confluence | [Find answers in your docs](/docs/claude-tag/users/use-cases/find-answers), [review documents against a checklist](/docs/claude-tag/users/use-cases/review-documents) |
| Issue tracking | Linear, Jira, Asana | [Turn threads into tickets](/docs/claude-tag/users/use-cases/create-artifacts), [track projects](/docs/claude-tag/users/use-cases/track-projects) |
| Data warehouse | BigQuery, Snowflake | [Answer data questions](/docs/claude-tag/users/use-cases/answer-data-questions) with charts |
| Go-to-market | Salesforce, HubSpot, Gong | [Pull deal and account state](/docs/claude-tag/users/use-cases/pull-deal-state) |
| Monitoring | Datadog, Sentry, PagerDuty | [Watch monitors and alerts](/docs/claude-tag/users/use-cases/watch-monitors) |
| Code | GitHub | [Fix bugs](/docs/claude-tag/users/use-cases/fix-bugs), [work with GitHub](/docs/claude-tag/users/use-cases/work-with-github), open pull requests, follow CI |

If a connection your work needs is missing, an admin can [add it](/docs/claude-tag/admins/add-connections).
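
To work out what to ask an admin for, it can help to read the "Connections needed" column as rules: each use case needs at least one tool from each of its required groups. The following is a minimal sketch of that reading, not a Claude Tag API. The names `REQUIRED`, `missing`, and `available` are hypothetical, and the sketch assumes optional connections can be ignored. It also simplifies two entries: data questions are treated as warehouse queries (charts from Slack history need no connection), and the marketing entry leaves out the warehouse used for the metrics digest.

```python
# Hypothetical planning helper, not part of Claude Tag.
# Assumption: a use case is ready when every group has at least one connected tool.
DOCS = {"Google Drive", "Notion", "Confluence"}

# Required groups per use case; optional connections are left out.
REQUIRED = {
    "Catch up": [],
    "Work from your own channel": [],
    "Triage requests": [],
    "Turn threads into docs and tickets": [],
    "Track projects and chase approvals": [],
    "Find answers in your docs": [DOCS],
    "Review documents against a checklist": [DOCS],
    # Simplification: covers warehouse queries only.
    "Answer data questions": [{"BigQuery", "Snowflake", "Redshift"}],
    "Fix bugs": [{"GitHub"}],
    "Work with GitHub": [{"GitHub"}],
    "Watch monitors and alerts": [{"Datadog", "Sentry", "PagerDuty"}],
    "Pull deal and account state": [{"Salesforce", "HubSpot", "Gong"}],
    # Simplification: omits the warehouse needed for the metrics digest.
    "Claude Tag for marketing teams": [{"HubSpot", "Salesforce"}, DOCS],
}


def missing(use_case, connected):
    """Return each unmet group as a sorted list; any one tool in it would do."""
    return [sorted(group) for group in REQUIRED[use_case] if not group & connected]


def available(connected):
    """Return the use cases that have no unmet groups."""
    return [name for name in REQUIRED if not missing(name, connected)]


# Hypothetical channel with GitHub and Notion connected.
channel = {"GitHub", "Notion"}
print(available(channel))
print(missing("Claude Tag for marketing teams", channel))  # [['HubSpot', 'Salesforce']]
```

In this example, Notion already satisfies the docs group for the marketing use case, so the request to the admin would be HubSpot or Salesforce.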

## Related resources

* [Prompt library](/docs/claude-tag/users/prompt-library): the prompts from every use case, plus the operational ones, on one page
* [Good habits](/docs/claude-tag/users/good-habits): make any of these use cases reliable
* [Set up routines](/docs/claude-tag/users/proactivity): turn any use case into a scheduled job