# Control when Claude Tag responds
Source: https://claude.com/docs/claude-tag/users/when-claude-responds

What Claude Tag does with a channel message nobody tagged it in, and how to turn unprompted replies off for a thread or a channel. Read this if Claude is replying too much or has gone quiet.

Claude replies without an @-mention in one-to-one DMs, in any thread it's already part of, and to channel and group DM messages it judges warrant a reply. In a channel, Claude reads the messages and replies to some of them on its own, so an @-mention guarantees a reply but isn't required for one. This page covers how Claude decides whether to reply to a message nobody tagged it in, how to turn those replies off for a thread or a whole channel, and which messages never get a reply. Work Claude does on a schedule rather than in reply to a message is a [routine](/docs/claude-tag/users/proactivity), which has its own controls.

## What triggers a response

Whether Claude replies to a message without an @-mention depends on where you send it.

| Where you write | Replies without an @-mention? |
| :- | :- |
| A one-to-one DM with Claude | Always. Every message is addressed to Claude already |
| A thread Claude is already in | Yes, unless you've [quieted the thread](#quiet-one-conversation). Once Claude has joined, every reply there reaches it without another mention |
| A channel, top-level | Sometimes, under the default [**How Claude participates**](#turn-automatic-replies-on-or-off) setting. [What Claude does with a channel message](#what-claude-does-with-a-channel-message) describes how it decides. Include `@Claude` to guarantee a reply, or [turn unprompted replies off](#quiet-the-whole-channel) |
| A group DM that includes Claude, top-level | Sometimes. See [When Claude replies in a group DM](/docs/claude-tag/users/group-dms#when-claude-replies-in-a-group-dm) |
| A message another app or bot posted | No. Claude reads it as context. To get a reply, have the app include `@Claude` in its message. [Messages from other apps and bots](#messages-from-other-apps-and-bots) covers when that mention goes unanswered |
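
The table above can be read as a small lookup. This is a minimal sketch of its rows, not Claude Tag's implementation. The names `Where`, `replies_without_mention`, and the flags are hypothetical, and checking the bot row first is an assumption.

```python
from enum import Enum, auto


class Where(Enum):
    """Hypothetical labels for the places a message can be written."""
    DM = auto()
    JOINED_THREAD = auto()  # a thread Claude is already in
    CHANNEL_TOP = auto()
    GROUP_DM_TOP = auto()


def replies_without_mention(
    where: Where,
    from_bot: bool = False,
    thread_quieted: bool = False,
    mention_only: bool = False,
) -> str:
    """Hypothetical helper: answer the table's question for an untagged message."""
    if from_bot:
        return "no"  # assumption: the bot row overrides the location rows
    if where is Where.DM:
        return "always"
    if where is Where.JOINED_THREAD:
        return "no" if thread_quieted else "yes"
    if where is Where.CHANNEL_TOP and mention_only:
        return "no"  # unprompted replies are turned off for the channel
    return "sometimes"  # left to Claude's judgment


print(replies_without_mention(Where.CHANNEL_TOP))  # sometimes
```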

When you @-mention Claude in a channel, it reacts to your message with an emoji within a few seconds to show that it picked the message up. The message goes to the channel's own [session](/docs/claude-tag/concepts/glossary#session), the one Claude works from at the channel's top level. Claude then answers in a thread under your message, or starts a [working session](/docs/claude-tag/concepts/how-it-works) in that thread when the request needs investigation, tools, or a longer exchange.

Once a working session starts, a working indicator with a **Stop** button appears at the bottom of the thread. A reaction with no indicator doesn't mean Claude missed you. It picked your message up and is either still deciding or answering directly in the thread.

You can change how much Claude replies on its own. You can [quiet a single thread](#quiet-one-conversation), [turn unprompted replies off for a whole channel](#turn-automatic-replies-on-or-off), or [tell Claude which kinds of untagged messages to answer](#what-claude-does-with-a-channel-message).

## What Claude does with a channel message

Under the default [**Respond automatically**](#turn-automatic-replies-on-or-off) option, Claude reads top-level messages and thread replies in a channel it belongs to, whether anyone tagged it or not, unless it has [stopped reading the channel](#when-claude-stops-reading-a-channel). For each message, Claude weighs the channel's recent messages, the channel's [memory](/docs/claude-tag/users/memory), and any instructions your admin has set or a channel member has asked it to remember. It then does one of these things.

* **Nothing.** This is the usual outcome, especially in a channel where nobody has told Claude which kinds of messages to answer.
* **An offer to help.** When a thread leaves a concrete next step Claude could take for someone, Claude may offer in that thread to take it. The offer is either a one-line reply everyone can see or a [private suggestion](#private-suggestions-from-claude) only that person can see.
* **A short reply in a thread under the message.** Claude may reply on its own when it already has the answer, from the channel's history or its memory, and the answer fits in one message. Replies of this kind carry the plain name **Claude**; see [The name on a reply](#the-name-on-a-reply).
* **A working session in the message's thread.** When a message needs investigation, tools, or a longer exchange, Claude starts a working session there and posts the work in that thread. For an untagged message, Claude does this only when someone in the channel has told it to pick up that kind of work, as described below the list.
* **A hand-off to work already in progress.** When a message adds to something Claude is already working on in another thread, for example a new detail about a bug it's investigating, Claude passes the message to that working session instead of replying. Claude posts nothing in the channel when it does this; anything the new information changes, it reports in the thread where the work is happening.

To have Claude answer more kinds of untagged messages in a channel, tell it which kinds, in the channel, and ask it to remember. For example, `@Claude remember for this channel: answer questions about the deploy process without waiting to be tagged` saves the instruction to channel memory, and Claude applies it to everyone's messages there. Claude also records in channel memory whether people in the channel act on its unprompted replies or ignore them, and replies less in a channel that ignores them. [What Claude Tag remembers](/docs/claude-tag/users/memory) covers how to see and change what it saved.
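
The five outcomes for an untagged message can be sketched as a function that lists which outcomes are possible. In practice Claude makes a judgment rather than following fixed rules, so treat this as a rough model only. The `Signals` fields and `possible_actions` are hypothetical.

```python
from dataclasses import dataclass


@dataclass
class Signals:
    """Hypothetical inputs standing in for Claude's reading of a message."""
    adds_to_active_work: bool = False   # relates to a session in another thread
    needs_investigation: bool = False   # needs tools or a longer exchange
    told_to_pick_up: bool = False       # the channel asked for this kind of work
    short_answer_known: bool = False    # answer is known and fits one message
    concrete_next_step: bool = False    # Claude could take a step for someone


def possible_actions(s: Signals) -> list[str]:
    """Hypothetical helper listing the possible outcomes for an untagged message."""
    if s.adds_to_active_work:
        return ["hand-off"]  # passed to that session instead of replying
    actions = ["nothing"]  # the usual outcome
    if s.needs_investigation and s.told_to_pick_up:
        actions.append("working session")
    if s.short_answer_known:
        actions.append("short reply")
    if s.concrete_next_step:
        actions.append("offer")
    return actions


# Without a remembered instruction, an untagged request starts no session.
print(possible_actions(Signals(needs_investigation=True)))  # ['nothing']
```

The `told_to_pick_up` flag is what a remembered channel instruction changes: the same message can start a working session only once it's set.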

### Private suggestions from Claude

A private suggestion is a card Claude posts in a thread that only one person in the channel can see. It's labeled "From Claude, only you can see this" and states what Claude offers to do for you, with two buttons.

* **Yes, do it**: Claude takes the suggestion as your request and starts on it in the thread. The card disappears, and a message everyone in the thread can see says you accepted the suggestion and quotes it.
* **No thanks**: the card disappears, and Claude posts nothing.

A suggestion expires after a day. To have Claude do the work after that, @-mention Claude in the thread. To stop suggestions for yourself or for a whole channel, see [Stop private suggestions](#stop-private-suggestions).
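
A minimal sketch of a suggestion's lifecycle. `Suggestion`, `press`, and the wording of the public message are hypothetical.

```python
from dataclasses import dataclass
from datetime import datetime, timedelta
from typing import Optional

LIFETIME = timedelta(days=1)  # a suggestion expires after a day


@dataclass
class Suggestion:
    """Hypothetical model of a card only one person can see."""
    text: str
    posted_at: datetime
    visible: bool = True

    def press(self, button: str, now: datetime) -> Optional[str]:
        """Return the message posted to the thread, or None if nothing is posted."""
        if not self.visible or now - self.posted_at >= LIFETIME:
            return None  # dismissed or expired: @-mention Claude instead
        self.visible = False  # either button removes the card
        if button == "Yes, do it":
            return f"Accepted suggestion: {self.text}"  # hypothetical wording
        return None  # "No thanks" posts nothing


card = Suggestion("Draft the release notes", datetime(2025, 1, 1, 9, 0))
print(card.press("Yes, do it", datetime(2025, 1, 1, 10, 0)))
```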

## Turn automatic replies on or off

Each channel's **How Claude participates** setting controls when Claude replies to the channel's messages.

| Option | What Claude does |
| :- | :- |
| **Only when @-mentioned** | Waits for a person to @-mention it. In a thread it's already part of, it can also reply without a mention |
| **Respond automatically** (the default) | May reply to a message it judges warrants one, as [What Claude does with a channel message](#what-claude-does-with-a-channel-message) describes |
| **Always awake** | Replies as it does under **Respond automatically**, and [keeps reading the channel](#when-claude-stops-reading-a-channel) however quiet or busy the channel gets |
| **Start a thread session for every top-level message** | Starts a [working session](/docs/claude-tag/concepts/how-it-works) in a thread under a workspace member's new top-level message, whether the message tags Claude or not. Some messages don't start one |

Each channel has its own copy of the setting, and there is no workspace- or organization-wide version. To make Claude mention-only across many channels, select **Only when @-mentioned** in each one.
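
The per-channel scope can be pictured as one stored value per channel with a default and no parent value to inherit from. This sketch is a mental model, not an API; `ChannelSettings`, its methods, and the channel names are hypothetical.

```python
from enum import Enum


class Participation(Enum):
    """The four options of How Claude participates."""
    MENTION_ONLY = "Only when @-mentioned"
    AUTO = "Respond automatically"
    ALWAYS_AWAKE = "Always awake"
    THREAD_PER_MESSAGE = "Start a thread session for every top-level message"


class ChannelSettings:
    """Hypothetical store: one value per channel, no workspace-wide value."""

    def __init__(self) -> None:
        self._by_channel: dict[str, Participation] = {}

    def get(self, channel: str) -> Participation:
        # A channel nobody has changed uses the default option.
        return self._by_channel.get(channel, Participation.AUTO)

    def set(self, channel: str, option: Participation) -> None:
        self._by_channel[channel] = option


settings = ChannelSettings()
for name in ("#eng", "#support"):  # hypothetical channels, changed one by one
    settings.set(name, Participation.MENTION_ONLY)

print(settings.get("#eng").value)     # Only when @-mentioned
print(settings.get("#design").value)  # Respond automatically
```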

All three places below change the same setting, so a change you make in one appears in the others.

| Where | How |
| :- | :- |
| In Slack | Ask Claude in the channel, for example "@Claude only respond in this channel when someone @-mentions you" or "@Claude respond to messages here even when nobody mentions you." Claude confirms the change. |
| The channel's Configure page | Open the **Configure** link in the footer of any Claude reply in the channel, switch the **Respond automatically** toggle, and click **Save**. See [Configure Claude for a channel](/docs/claude-tag/users/good-habits#configure-claude-for-a-channel). |
| Claude Tag admin settings (Owners and Claude Tag admins) | Go to [**Organization settings > Claude Tag**](https://claude.ai/admin-settings/claude-tag?access=channels), select the channel on the **Channels** tab, and switch **Respond automatically** on the channel's **General** tab. |

An Owner or a [Claude Tag admin](/docs/claude-tag/admins/restrict-access#delegate-claude-tag-administration) can set [**Channel member edits**](/docs/claude-tag/admins/attach-to-scope#restrict-who-can-set-channel-instructions) to **Block** for a channel, a workspace, or all of Slack. When the setting is **Block**, Claude declines to change **How Claude participates** when anyone asks in Slack, and channel members can't change **How Claude participates** on the channel's Configure page. An Owner or a Claude Tag admin can still change the setting in Claude Tag admin settings, and a [channel manager](/docs/claude-tag/admins/restrict-access#delegate-channel-setup-to-channel-managers) can still change it on the Configure page of a channel assigned to them.
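
Who can change the setting, and where, can be sketched as a permission check. `can_change`, the role strings, and the place strings are hypothetical. It returns `None` for an Owner or a Claude Tag admin on the Configure page under **Block**, a case this page doesn't cover.

```python
ADMIN_ROLES = {"owner", "claude_tag_admin"}  # hypothetical role names


def can_change(
    role: str,
    place: str,
    member_edits_blocked: bool,
    manages_channel: bool = False,
) -> bool | None:
    """Hypothetical check for changing How Claude participates."""
    if place == "admin_settings":
        return role in ADMIN_ROLES  # Block doesn't affect this place
    if not member_edits_blocked:
        return True  # Slack and the Configure page are both open
    if place == "slack":
        return False  # under Block, Claude declines whoever asks
    if role in ADMIN_ROLES:
        return None  # not covered here; admin settings still work
    # Under Block, members can't use Configure; an assigned manager can.
    return role == "channel_manager" and manages_channel


print(can_change("owner", "slack", member_edits_blocked=True))  # False
```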

The setting covers the channel's messages, not DMs. To quiet a single thread instead of the whole channel, [ask Claude in that thread](#quiet-one-conversation).

Until Claude has joined a channel, you see "@-mention Claude in this channel to activate" in place of the options under **How Claude participates**, both on the Configure page and on the channel's page in Claude Tag admin settings. You see the same line in a channel shared across workspaces that all belong to your Claude organization, because Claude runs there with your organization's default settings only. [Messages that never get a reply](#messages-that-never-get-a-reply) covers shared channels in more detail.

> [!NOTE]
>
> Separately from **How Claude participates**, an Owner or a Claude Tag admin can [turn Claude off in channels](/docs/claude-tag/admins/workspaces#turn-claude-tag-on-or-off-and-set-the-version-for-a-scope).

## Messages from other apps and bots

Claude reads a message that another Slack app or bot posts as channel context, and replies to it only when the message includes `@Claude`. Claude treats alerts an integration posts, messages a Slack workflow posts, and messages from any other bot the same way.

A bot's `@Claude` at the channel's top level gets a reply in a thread under that message, unless any of these is true:

* The channel's [**Respond automatically**](#turn-automatic-replies-on-or-off) setting is off.
* The channel is a [Slack Connect channel](/docs/claude-tag/admins/restrict-access#when-claude-does-not-answer-in-a-slack-connect-channel), shared with another company. Claude reads what apps, bots, and workflows post there as context but doesn't reply to them.

In both cases, a person's mention still reaches Claude, as long as Claude is [turned on in the channel](#messages-that-never-get-a-reply).
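
If you maintain the integration, this sketch builds a message body for Slack's `chat.postMessage` method that mentions Claude, and models when that mention gets a reply. Slack writes a user mention as `<@USER_ID>` in message text. The IDs and both helper functions are hypothetical, and the sketch builds the payload without sending it.

```python
import json

CLAUDE_USER_ID = "U000CLAUDE"  # hypothetical: use Claude's ID in your workspace


def alert_payload(channel_id: str, alert: str) -> dict[str, str]:
    """Hypothetical helper: a chat.postMessage body that mentions Claude."""
    return {"channel": channel_id, "text": f"<@{CLAUDE_USER_ID}> triage this: {alert}"}


def bot_message_gets_reply(text: str, mention_only: bool, slack_connect: bool) -> bool:
    """Hypothetical model of the rules for a top-level bot message."""
    if f"<@{CLAUDE_USER_ID}>" not in text:
        return False  # read as context only
    return not (mention_only or slack_connect)


payload = alert_payload("C000ALERTS", "checkout error rate is up")  # hypothetical
print(json.dumps(payload))
print(bot_message_gets_reply(payload["text"], False, False))  # True
```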

Because Claude reads those messages, when a person asks about an alert a bot posted, Claude can answer from it. To have Claude act on what an integration posts, mention it in the channel or in the message's thread. For example, reply to a bot-posted alert with `@Claude triage this`. To have Claude check the channel on a schedule and post what needs attention, set up a [routine](/docs/claude-tag/users/proactivity).

## The name on a reply

Claude doesn't post every reply under the same display name. The name shows which kind of work produced the reply, in two forms:

* **Claude**, the name alone: the reply comes from Claude's ambient presence in the channel, including unprompted replies.
* **Claude** followed by a short description of the task in square brackets: the reply comes from a [working session](/docs/claude-tag/concepts/how-it-works) handling that task in its thread. The description changes with every task, so a channel might show something like `Claude [reviewing the launch checklist]`, `Claude [debugging a failing deploy]`, or `Claude [summarizing customer feedback]`.
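
The two forms can be told apart with a pattern match. A minimal sketch, assuming the name always looks exactly like the examples above (one space before the bracket); `task_from_name` is hypothetical.

```python
import re
from typing import Optional

# Assumption: "Claude" alone, or "Claude [task]" with a single space.
NAME_PATTERN = re.compile(r"Claude(?: \[(?P<task>.+)\])?")


def task_from_name(display_name: str) -> Optional[str]:
    """Hypothetical helper: the task for a working session, None for ambient."""
    match = NAME_PATTERN.fullmatch(display_name)
    if match is None:
        raise ValueError(f"not a Claude display name: {display_name!r}")
    return match["task"]


print(task_from_name("Claude"))  # None
print(task_from_name("Claude [debugging a failing deploy]"))  # debugging a failing deploy
```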

## Make a channel quieter

If Claude is replying to messages that weren't meant for it, turn that down from inside the channel.

### Quiet one conversation

Tell Claude in the thread to respond only when mentioned.

```text wrap theme={null}
@Claude only respond when I @-mention you
```

Claude stops following that thread, and the rest of the channel is unaffected. This is the fix when one busy thread is the noise. The [`!mute` command](/docs/claude-tag/users/commands#mute-or-unmute-a-thread) goes further and silences the thread entirely; `@Claude !unmute`, or an @-mention that carries a request, turns it back on. Selecting the thumbs-down button under one of Claude's replies also mutes the thread, as [Thumbs-down button and muting](/docs/claude-tag/users/commands#thumbs-down-button-and-muting) describes.
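
The difference between quieting and muting can be sketched as three thread states. The state and event names are hypothetical, and the sketch doesn't track whether a muted thread was quieted first.

```python
from enum import Enum, auto


class ThreadState(Enum):
    """Hypothetical labels for how Claude treats a thread it has joined."""
    FOLLOWING = auto()  # replies without a mention
    QUIET = auto()      # replies only when mentioned
    MUTED = auto()      # silent


def next_state(state: ThreadState, event: str) -> ThreadState:
    """Hypothetical transition function; unknown events change nothing."""
    if event == "ask_mention_only":
        return ThreadState.QUIET
    if event in ("!mute", "thumbs_down"):
        return ThreadState.MUTED
    if state is ThreadState.MUTED and event in ("!unmute", "mention_with_request"):
        return ThreadState.FOLLOWING  # turns the thread back on
    return state


state = next_state(ThreadState.FOLLOWING, "thumbs_down")
print(state.name)  # MUTED
print(next_state(state, "mention_with_request").name)  # FOLLOWING
```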

### Quiet the whole channel

Set the channel's [**How Claude participates**](#turn-automatic-replies-on-or-off) setting to **Only when @-mentioned**. From Slack, ask Claude directly.

```text wrap theme={null}
@Claude only respond in this channel when someone @-mentions you directly.
```

Claude confirms the change, which applies to everyone in the channel, not just to you. You can make the same change under **How Claude participates** on the channel's Configure page, and an Owner or a [Claude Tag admin](/docs/claude-tag/admins/restrict-access#delegate-claude-tag-administration) can change it in [Claude Tag admin settings](https://claude.ai/admin-settings/claude-tag). If Claude declines because an Owner or a Claude Tag admin has locked the channel's settings, ask one of them to make the change in Claude Tag admin settings, as [Turn automatic replies on or off](#turn-automatic-replies-on-or-off) describes.

Threads Claude already joined keep forwarding replies, so quiet those individually with the in-thread line above. The [`!mute` command](/docs/claude-tag/users/commands#mute-or-unmute-a-thread) quiets one thread at a time and does nothing at a channel's top level.

### Stop private suggestions

You can stop [private suggestions](#private-suggestions-from-claude) for yourself or for everyone in a channel.

* **For yourself**: open the **⋯** menu on a suggestion and select **Mute for a week**. The channel's [Configure page](/docs/claude-tag/users/good-habits#configure-claude-for-a-channel) opens and mutes suggestions for you for 7 days, in every channel of your organization. Other people still get theirs. To end the mute early, select **Unmute** in the "Suggestions muted for you" bar on any channel's Configure page. A suggestion in a channel without a Configure page has no **⋯** menu, but a mute you set from another channel's suggestion covers it.
* **For the whole channel**: select **Only when @-mentioned** under **How Claude participates**, as [Turn automatic replies on or off](#turn-automatic-replies-on-or-off) describes. Claude then sends no suggestions in that channel.
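
The two controls above have different scopes: the mute follows a person across channels, and the setting belongs to one channel. A minimal sketch, with hypothetical function, user, and channel names.

```python
from datetime import datetime, timedelta

MUTE_LENGTH = timedelta(days=7)

muted_until: dict[str, datetime] = {}    # keyed by person, so it covers every channel
mention_only_channels: set[str] = set()  # keyed by channel, so it covers everyone


def mute_for_a_week(user: str, now: datetime) -> None:
    """Hypothetical helper for the Mute for a week menu item."""
    muted_until[user] = now + MUTE_LENGTH


def may_get_suggestion(user: str, channel: str, now: datetime) -> bool:
    """Hypothetical check: True if neither control blocks a suggestion."""
    if channel in mention_only_channels:
        return False
    return now >= muted_until.get(user, now)  # no entry means not muted


start = datetime(2025, 1, 1)
mute_for_a_week("ana", start)  # hypothetical user
print(may_get_suggestion("ana", "#eng", start + timedelta(days=3)))  # False
print(may_get_suggestion("ben", "#eng", start + timedelta(days=3)))  # True
```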

### Remove Claude Tag from the channel

When quieting isn't enough, end Claude's presence in the channel.

```text wrap theme={null}
/remove @Claude
```

Claude can no longer read or post in that channel. Any member can run this command unless your Slack admin restricts it. Admins have further options, up to full removal from the workspace, described in [Restrict where Claude Tag operates](/docs/claude-tag/admins/restrict-access).

## When Claude stops reading a channel

Under the default [**Respond automatically**](#turn-automatic-replies-on-or-off) option, unless the channel is [attached to on-call](/docs/claude-tag/admins/setup-oncall), Claude can stop reading the channel's top-level messages and messages in threads it isn't part of when either of these happens:

* **Message volume.** Claude counts the messages posted in the channel since it last posted there itself, and can stop reading when the count gets high enough.
* **Inactivity.** Claude can stop reading if it hasn't posted or been @-mentioned in the channel for a while.

Claude posts no notice when it stops.

To get Claude's attention again, mention `@Claude` in the channel. A mention from a person reaches Claude in both situations, and once Claude posts its reply, it reads the channel's messages again. A mention inside another app's or bot's message works the same way, except in the [cases that block a bot's reply](#messages-from-other-apps-and-bots).
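
The stop-and-resume behavior can be sketched as a counter and a timer. This page doesn't state the thresholds, so the values passed in below are placeholders, and `ChannelReader` and its methods are hypothetical. The sketch tracks when Claude can stop reading.

```python
from dataclasses import dataclass
from datetime import datetime, timedelta


@dataclass
class ChannelReader:
    """Hypothetical model of when Claude reads top-level channel messages."""
    last_activity: datetime  # Claude's last post or @-mention
    max_messages: int        # placeholder threshold
    max_idle: timedelta      # placeholder threshold
    exempt: bool = False     # Always awake, or attached to on-call
    since_post: int = 0      # messages since Claude last posted
    may_stop: bool = False

    def on_message(self, now: datetime, person_mention: bool = False) -> bool:
        """Return False if Claude may have stopped reading, otherwise True."""
        self.since_post += 1
        too_many = self.since_post >= self.max_messages
        too_idle = now - self.last_activity >= self.max_idle
        if not self.exempt and (too_many or too_idle):
            self.may_stop = True  # Claude can stop reading; posts no notice
        if person_mention:
            self.last_activity = now
            return True  # a person's mention gets through either way
        return not self.may_stop

    def on_claude_post(self, now: datetime) -> None:
        """Posting resets the count and the timer and resumes reading."""
        self.since_post = 0
        self.last_activity = now
        self.may_stop = False


t = datetime(2025, 1, 1)
reader = ChannelReader(t, max_messages=3, max_idle=timedelta(days=1))  # placeholders
print([reader.on_message(t) for _ in range(3)])  # [True, True, False]
```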

If unprompted replies don't come back after Claude answers a mention, check **How Claude participates** on the channel's [Configure page](/docs/claude-tag/users/good-habits#configure-claude-for-a-channel). Answering a mention doesn't change the setting, so if the page shows **Only when @-mentioned**, change it to **Respond automatically** in one of the three places listed in [Turn automatic replies on or off](#turn-automatic-replies-on-or-off).

## Messages that never get a reply

In a few cases, Claude doesn't answer even when the message includes a mention:

* **Editing a message to add the mention.** An edit doesn't trigger a response. Delete the message and send a new one with `@Claude` included.
* **Channels with guest accounts.** By default, Claude is off in channels that include guests; an Owner or a Claude Tag admin can turn it on for a channel, a workspace, or all of Slack. Ask whoever runs your Claude plan, or send them [the guest access setting](/docs/claude-tag/admins/restrict-access#restrict-guest-channels).
* **Channels shared across workspaces connected to different Claude organizations.** Every workspace where Claude runs is connected to a Claude organization, the account a company sets up for Claude. When a channel is shared across workspaces connected to different Claude organizations, Claude won't reply there and posts a refusal message instead. You can't tell from Slack how a workspace is connected; the refusal message itself is the signal. Use a channel that belongs to one workspace, or send Claude a DM.
* **Slack Connect channels.** By default, Claude is off in [channels shared with another company](/docs/claude-tag/admins/restrict-access#slack-connect-channels), and a mention there gets no reply and no notice. An Owner or a Claude Tag admin can turn it on for a channel, a workspace, or all of Slack. Ask whoever runs your Claude plan to change [**How should Claude work in channels with guests**](/docs/claude-tag/admins/restrict-access#slack-connect-channels).

When the workspaces sharing a channel all belong to one Claude organization and an admin hasn't turned Claude off for these channels, Claude replies there, but with only your organization's default access and settings. The repositories, instructions, and memory set up for that channel or its workspaces don't apply, and from time to time Claude posts a notice in the thread explaining this. Where guest access is restricted, the guest check above still applies first.
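
To troubleshoot an unanswered mention, the cases above can be checked one at a time. This is a sketch: `Channel`, its fields, and `mention_outcome` are hypothetical. It's meant for a channel that matches one case; the only order this page gives is the guest check coming before the shared-channel reply.

```python
from dataclasses import dataclass


@dataclass
class Channel:
    """Hypothetical description of a channel; defaults match a plain channel."""
    has_guests: bool = False
    guests_allowed: bool = False         # off by default
    slack_connect: bool = False
    slack_connect_allowed: bool = False  # off by default
    workspaces: int = 1                  # workspaces sharing the channel
    claude_orgs: int = 1                 # Claude organizations behind them
    shared_turned_off: bool = False      # admin turned Claude off for shared channels


def mention_outcome(channel: Channel, added_by_edit: bool = False) -> str:
    """Hypothetical helper for a channel that matches one of the cases."""
    if added_by_edit:
        return "no reply"  # an edit doesn't trigger a response
    if channel.has_guests and not channel.guests_allowed:
        return "no reply"
    if channel.slack_connect:
        return "reply" if channel.slack_connect_allowed else "no reply"
    if channel.claude_orgs > 1:
        return "refusal message"
    if channel.workspaces > 1:
        return "no reply" if channel.shared_turned_off else "reply with org defaults"
    return "reply"


print(mention_outcome(Channel(workspaces=2, claude_orgs=2)))  # refusal message
```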

To confirm a channel's setting, check **How Claude participates** on its [Configure page](/docs/claude-tag/users/good-habits#configure-claude-for-a-channel). To confirm an instruction Claude saved, ask `@Claude what do you remember about responding in this channel?`, and see [What Claude Tag remembers](/docs/claude-tag/users/memory) for where instructions are stored and how to change them.

## Related resources

* [Customize Claude Tag](/docs/claude-tag/admins/customize): the settings only an admin can change, if channel memory isn't enough
* [Restrict where Claude Tag operates](/docs/claude-tag/admins/restrict-access): the admin-side controls, from guest channels to full removal